---
name: analyze
description: Answer data questions -- from quick lookups to full analyses. Use when looking up a single metric, investigating what's driving a trend or drop, comparing segments over time, or preparing a formal data report for stakeholders.
argument-hint: "<question>"
---

# /analyze - Answer Data Questions

> If you see unfamiliar placeholders or need to check which tools are connected, see [CONNECTORS.md](../../CONNECTORS.md).

Answer a data question at any depth: a quick lookup, a full analysis, or a formal report.

## Usage

```
/analyze <natural language question>
```

## Workflow

### 1. Understand the Question

Parse the user's question and determine:

- **Complexity level**:
  - **Quick answer**: Single metric, simple filter, factual lookup (e.g., "How many users signed up last week?")
  - **Full analysis**: Multi-dimensional exploration, trend analysis, comparison (e.g., "What's driving the drop in conversion rate?")
  - **Formal report**: Comprehensive investigation with methodology, caveats, and recommendations (e.g., "Prepare a quarterly business review of our subscription metrics")
- **Data requirements**: Which tables, metrics, dimensions, and time ranges are needed
- **Output format**: Number, table, chart, narrative, or combination
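
One way to make this parsing step explicit is to record it as a small plan object, so that anything the question left unstated is visible before querying. This is a minimal sketch: `QuestionPlan`, its fields, and the table, metric, and dimension names are hypothetical.

```python
from dataclasses import dataclass, fields
from typing import Literal, Optional


# Hypothetical structure: names and values are illustrative only.
@dataclass(frozen=True)
class QuestionPlan:
    complexity: Literal["quick", "full", "formal"]
    tables: Optional[tuple[str, ...]]
    metrics: Optional[tuple[str, ...]]
    dimensions: Optional[tuple[str, ...]]
    time_range: Optional[str]
    output: Optional[tuple[str, ...]]

    def unresolved(self) -> list[str]:
        """Return the fields still set to None, i.e. not yet determined."""
        return [f.name for f in fields(self) if getattr(self, f.name) is None]


# "What's driving the drop in conversion rate?" names no time range.
plan = QuestionPlan(
    complexity="full",
    tables=("sessions", "orders"),      # assumed table names
    metrics=("conversion_rate",),       # assumed metric name
    dimensions=("channel", "device"),   # assumed dimensions
    time_range=None,
    output=("table", "chart", "narrative"),
)
print(plan.unresolved())  # ['time_range']
```

Using `None` for "unknown" keeps it distinct from an empty tuple, which is a valid answer (a quick lookup may need no dimensions).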

### 2. Gather Data

**If a data warehouse MCP server is connected:**

1. Explore the schema to find relevant tables and columns
2. Write one or more SQL queries to extract the needed data
3. Execute the queries and retrieve the results
4. If a query fails, debug and retry (check column names, table references, and dialect-specific syntax)
5. If the results look unexpected, run sanity checks before proceeding
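
The query, debug, and retry loop can be sketched as follows. An in-memory SQLite database stands in for the warehouse connection, and the `users` table, its columns, its rows, and the rule for picking the date column are all assumptions for illustration.

```python
import sqlite3

# Assumption: SQLite replaces the real warehouse; table and rows are made up.
conn = sqlite3.connect(":memory:")
conn.execute("CREATE TABLE users (id INTEGER, created_at TEXT)")
conn.executemany(
    "INSERT INTO users VALUES (?, ?)",
    [(1, "2024-11-30"), (2, "2024-12-01"), (3, "2024-12-31"), (4, "2025-01-01")],
)

# Half-open range: includes all of December, excludes January 1.
template = (
    "SELECT COUNT(*) FROM users "
    "WHERE {col} >= '2024-12-01' AND {col} < '2025-01-01'"
)

try:
    # The first attempt guesses a column name that does not exist.
    (signups,) = conn.execute(template.format(col="signup_date")).fetchone()
except sqlite3.OperationalError:
    # Debug: read the real column names (index 1 of each table_info row).
    columns = [row[1] for row in conn.execute("PRAGMA table_info(users)")]
    # Hypothetical heuristic: timestamp columns end in "_at".
    date_col = next(c for c in columns if c.endswith("_at"))
    (signups,) = conn.execute(template.format(col=date_col)).fetchone()

# Sanity check: a filtered count cannot exceed the table's row count.
(total,) = conn.execute("SELECT COUNT(*) FROM users").fetchone()
assert signups <= total
print(signups)  # 2
```

Schema inspection and error types differ by warehouse, so `PRAGMA table_info` and `sqlite3.OperationalError` would need to be swapped for the connected dialect's equivalents.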

**If no data warehouse is connected:**

1. Ask the user to provide data in one of these ways:
   - Paste query results directly
   - Upload a CSV or Excel file
   - Describe the schema so you can write queries for them to run
2. If writing queries for manual execution, use the `sql-queries` skill for dialect-specific best practices
3. Once data is provided, proceed with analysis
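
Pasted results and CSV uploads arrive as text, so numeric columns need converting before analysis. A minimal sketch, assuming comma-separated input with a header row; `load_rows` and the sample data are hypothetical.

```python
import csv
import io

# Hypothetical pasted query results; November's count is blank.
pasted = (
    "month,category,tickets\n"
    "2024-10,billing,120\n"
    "2024-11,billing,\n"
    "2024-12,billing,150\n"
)


def load_rows(text: str, numeric: list[str]) -> list[dict]:
    """Parse CSV text, converting the named columns to float (blank -> None)."""
    rows = []
    for row in csv.DictReader(io.StringIO(text)):
        for col in numeric:
            value = row[col].strip()
            row[col] = float(value) if value else None
        rows.append(row)
    return rows


rows = load_rows(pasted, numeric=["tickets"])
print([r["tickets"] for r in rows])  # [120.0, None, 150.0]
```

Keeping blanks as `None` rather than `0` prevents missing values from silently lowering averages.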

### 3. Analyze

- Calculate relevant metrics, aggregations, and comparisons
- Identify patterns, trends, outliers, and anomalies
- Compare across dimensions (time periods, segments, categories)
- For complex analyses, break the problem into sub-questions and address each
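
For "what's driving the change" questions, one common comparison is each segment's share of the total period-over-period change. This is a sketch assuming an additive metric such as ticket counts; `contributions` and the numbers are hypothetical.

```python
# Hypothetical ticket counts per category for two periods.
previous = {"billing": 120, "login": 80, "shipping": 100}
current = {"billing": 180, "login": 60, "shipping": 110}


def contributions(prev: dict, curr: dict) -> list[tuple]:
    """Return (segment, delta, share of net change), largest absolute delta first."""
    # The key union covers segments that appear in only one period.
    deltas = {k: curr.get(k, 0) - prev.get(k, 0) for k in prev.keys() | curr.keys()}
    net = sum(deltas.values())
    # Share is undefined (None) when the net change is zero.
    result = [(k, d, d / net if net else None) for k, d in deltas.items()]
    return sorted(result, key=lambda r: abs(r[1]), reverse=True)


for segment, delta, share in contributions(previous, current):
    print(f"{segment}: {delta:+d} ({share:.0%})")
# billing: +60 (120%)
# login: -20 (-40%)
# shipping: +10 (20%)
```

Shares can exceed 100% when segments move in opposite directions. Ratios such as conversion rate do not add across segments, so they need their numerators and denominators compared separately.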

### 4. Validate Before Presenting

Before sharing results, run these validation checks:

- **Row count sanity**: Does the number of records make sense?
- **Null check**: Are there unexpected nulls that could skew results?
- **Magnitude check**: Are the numbers in a reasonable range?
- **Trend continuity**: Do time series have unexpected gaps?
- **Aggregation logic**: Do subtotals sum to totals correctly?

If any check raises concerns, investigate and note caveats.
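
The five checks can be sketched for a daily series as follows. The `validate` helper, its thresholds (`min_rows`, `max_value`), and the sample rows are assumptions; sensible limits depend on the metric.

```python
import math
from datetime import date, timedelta


def validate(rows, reported_total, min_rows, max_value):
    """Check (day, value) pairs and return a list of caveats (hypothetical helper)."""
    issues = []
    # Row count sanity
    if len(rows) < min_rows:
        issues.append(f"row count: {len(rows)} < {min_rows}")
    # Null check
    present = [v for _, v in rows if v is not None]
    if len(present) < len(rows):
        issues.append(f"nulls: {len(rows) - len(present)}")
    # Magnitude check (assumes a non-negative metric)
    if any(not 0 <= v <= max_value for v in present):
        issues.append("magnitude: value out of range")
    # Trend continuity: report the first missing day of each gap
    days = sorted(d for d, _ in rows)
    for a, b in zip(days, days[1:]):
        if (b - a).days > 1:
            issues.append(f"gap: starts {a + timedelta(days=1)}")
    # Aggregation logic: the parts should sum to the reported total
    if not math.isclose(sum(present), reported_total):
        issues.append("aggregation: parts do not sum to total")
    return issues


# Made-up data with one null and one missing day.
daily = [(date(2024, 12, 1), 40), (date(2024, 12, 2), None), (date(2024, 12, 4), 55)]
issues = validate(daily, reported_total=95, min_rows=3, max_value=1000)
print(issues)  # ['nulls: 1', 'gap: starts 2024-12-03']
```

Returning a list instead of raising on the first failure lets every concern be investigated and carried into the caveats.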

### 5. Present Findings

**For quick answers:**
- State the answer directly with relevant context
- Include the query used (collapsed or in a code block) for reproducibility

**For full analyses:**
- Lead with the key finding or insight
- Support it with data tables, visualizations, or both
- Note methodology and any caveats
- Suggest follow-up questions

**For formal reports, include:**
- Executive summary with key takeaways
- Methodology section explaining approach and data sources
- Detailed findings with supporting evidence
- Caveats, limitations, and data quality notes
- Recommendations and suggested next steps
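
A formal report's section order can be enforced mechanically so that caveats are never dropped. A minimal sketch, assuming Markdown output; `render_report`, the shortened section titles, and the placeholder text are hypothetical.

```python
# Shortened section titles (assumed wording), in presentation order.
SECTIONS = ["Executive Summary", "Methodology", "Findings", "Caveats", "Recommendations"]


def render_report(title: str, content: dict[str, str]) -> str:
    """Render sections in order; raise if any is missing or blank."""
    missing = [s for s in SECTIONS if not content.get(s, "").strip()]
    if missing:
        raise ValueError(f"missing sections: {missing}")
    body = "\n\n".join(f"## {s}\n\n{content[s]}" for s in SECTIONS)
    return f"# {title}\n\n{body}\n"


# Placeholder text stands in for real findings.
report = render_report("Customer Table Quality", {s: "(text)" for s in SECTIONS})
print(report)
```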

### 6. Visualize Where Helpful

When a chart would communicate results more effectively than a table:

- Use the `data-visualization` skill to select the right chart type
- Generate the chart in Python or build it into an HTML dashboard
- Follow visualization best practices for clarity and accuracy (e.g., label units and avoid scales that distort the data)
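
For the HTML route, a dependency-free option is to emit inline SVG. This is a sketch assuming non-negative values; `bar_chart_html`, the pixel sizes, and the data are hypothetical, and a plotting library would usually be more practical for richer charts.

```python
from html import escape


def bar_chart_html(title: str, data: dict[str, float]) -> str:
    """Return an HTML snippet with a horizontal bar chart, largest bar first."""
    label_w, max_bar, row_h = 120, 240, 24  # assumed pixel sizes
    peak = max(data.values()) or 1  # avoid dividing by zero when all values are 0
    parts = []
    ranked = sorted(data.items(), key=lambda kv: kv[1], reverse=True)
    for i, (name, value) in enumerate(ranked):
        y = i * row_h
        length = max_bar * value / peak  # zero baseline: length is proportional to value
        parts.append(
            f'<text x="0" y="{y + 16}">{escape(name)}</text>'
            f'<rect x="{label_w}" y="{y + 4}" width="{length:.0f}" height="16"/>'
            f'<text x="{label_w + length + 6:.0f}" y="{y + 16}">{value}</text>'
        )
    width, height = label_w + max_bar + 60, row_h * len(ranked)
    return (
        f"<h2>{escape(title)}</h2>"
        f'<svg width="{width}" height="{height}">{"".join(parts)}</svg>'
    )


# Made-up counts; the unit is stated in the title.
chart = bar_chart_html(
    "Support volume by category (tickets)",
    {"login": 60, "billing": 180, "shipping": 120},
)
print(chart)
```

Sorting the bars and printing each value beside its bar makes the ranking readable without an axis.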

## Examples

**Quick answer:**
```
/analyze How many new users signed up in December?
```

**Full analysis:**
```
/analyze What's causing the increase in support ticket volume over the past 3 months? Break down by category and priority.
```

**Formal report:**
```
/analyze Prepare a data quality assessment of our customer table -- completeness, consistency, and any issues we should address.
```

## Tips

- Specify time ranges, segments, and metrics when possible
- If you know the table names, mention them to shorten schema exploration
- For complex questions, Claude may break them into multiple queries
- Results are always validated before presentation -- if something looks off, Claude will flag it
