---
name: build-dashboard
description: Build an interactive HTML dashboard with charts, filters, and tables. Use when creating an executive overview with KPI cards, turning query results into a shareable self-contained report, building a team monitoring snapshot, or combining multiple charts with filters in one browser-openable file.
argument-hint: "<description> [data source]"
---

# /build-dashboard - Build Interactive Dashboards

> If you see unfamiliar placeholders or need to check which tools are connected, see [CONNECTORS.md](../../CONNECTORS.md).

Build a self-contained interactive HTML dashboard with charts, filters, tables, and professional styling. Opens directly in a browser -- no server or dependencies required.

## Usage

```
/build-dashboard <description of dashboard> [data source]
```

## Workflow

### 1. Understand the Dashboard Requirements

Determine:

- **Purpose**: Executive overview, operational monitoring, deep-dive analysis, team reporting
- **Audience**: Who will use this dashboard?
- **Key metrics**: What numbers matter most?
- **Dimensions**: What should users be able to filter or slice by?
- **Data source**: Live query, pasted data, CSV file, or sample data

### 2. Gather the Data

**If a data warehouse is connected:**
1. Query the necessary data
2. Embed the results as JSON within the HTML file
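
Embedding JSON inside a `<script>` tag breaks if a value contains `</script>`. A minimal build-time sketch, assuming the query results are already an array of plain objects (`toEmbeddedJson` and the example row are hypothetical):

```javascript
// Hypothetical build-time helper: serialize rows as a declaration for an inline script
function toEmbeddedJson(name, rows) {
    // Escaping "<" keeps values such as "</script>" from closing the tag early
    const json = JSON.stringify(rows).replace(/</g, '\\u003c');
    return `const ${name} = ${json};`;
}

// Illustrative row only
const snippet = toEmbeddedJson('DATA', [{ region: 'West', note: '</script>' }]);
```

The browser decodes `\u003c` back to `<` when it evaluates the script, so the embedded values are unchanged.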

**If data is pasted or uploaded:**
1. Parse and clean the data
2. Embed as JSON in the dashboard
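
One way to handle the parse-and-clean step, sketched under the assumption of comma-separated input with a header row and double-quoted fields (`parseCsv` and `cleanCell` are hypothetical names):

```javascript
// Hypothetical helper: blank cells become null, numeric-looking cells become numbers
function cleanCell(raw = '') {
    const value = raw.trim();
    if (value === '') return null;
    const num = Number(value);
    return Number.isFinite(num) ? num : value;
}

// Hypothetical helper: assumes a header row and "" as the escape for a literal quote
function parseCsv(text) {
    const records = [];
    let record = [];
    let field = '';
    let inQuotes = false;

    for (let i = 0; i < text.length; i++) {
        const ch = text[i];
        if (inQuotes) {
            if (ch === '"' && text[i + 1] === '"') {
                field += '"';
                i++; // skip the second quote of the pair
            } else if (ch === '"') {
                inQuotes = false;
            } else {
                field += ch;
            }
        } else if (ch === '"') {
            inQuotes = true;
        } else if (ch === ',') {
            record.push(field);
            field = '';
        } else if (ch === '\n') {
            record.push(field);
            records.push(record);
            record = [];
            field = '';
        } else if (ch !== '\r') {
            field += ch;
        }
    }
    record.push(field);
    records.push(record);

    // Drop fully blank lines, then map each record onto the header names
    const [header, ...body] = records.filter(r => r.some(cell => cell.trim() !== ''));
    return body.map(r =>
        Object.fromEntries(header.map((name, i) => [name.trim(), cleanCell(r[i])]))
    );
}

const parsedRows = parseCsv('region,revenue\n"West, US",1200\nEast,\n');
```

Numeric coercion strips leading zeros, so keep ID-like columns (ZIP codes, account numbers) as strings.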

**If working from a description without data:**
1. Create a realistic sample dataset matching the described schema
2. Note in the dashboard that it uses sample data
3. Provide instructions for swapping in real data
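
A seeded generator keeps sample data identical across rebuilds. A minimal sketch using a Park-Miller random number generator; the helper names, the `revenue` range, and the region and category values are all assumptions to be replaced with the described schema:

```javascript
// Park-Miller generator; seed must be an integer from 1 to 2147483646
function createRandom(seed) {
    let state = seed;
    return () => {
        state = (state * 16807) % 2147483647;
        return (state - 1) / 2147483646; // in [0, 1)
    };
}

// Hypothetical schema: synthetic values only, label them as sample data in the dashboard
function makeSampleRows(count, seed = 42) {
    const random = createRandom(seed);
    const pick = list => list[Math.floor(random() * list.length)];
    const start = Date.UTC(2024, 0, 1);
    const dayMs = 24 * 60 * 60 * 1000;

    return Array.from({ length: count }, () => ({
        // A random day in 2024 (366 days), formatted as YYYY-MM-DD
        date: new Date(start + Math.floor(random() * 366) * dayMs).toISOString().slice(0, 10),
        region: pick(['North', 'South', 'East', 'West']),
        category: pick(['Hardware', 'Software', 'Services']),
        revenue: Math.round(50 + random() * 450),
    }));
}

const sampleRows = makeSampleRows(200);
```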

### 3. Design the Dashboard Layout

Follow a standard dashboard layout pattern:

```
┌──────────────────────────────────────────────────┐
│  Dashboard Title                    [Filters ▼]  │
├────────────┬────────────┬────────────┬───────────┤
│  KPI Card  │  KPI Card  │  KPI Card  │ KPI Card  │
├────────────┴────────────┼────────────┴───────────┤
│                         │                        │
│    Primary Chart        │   Secondary Chart      │
│    (largest area)       │                        │
│                         │                        │
├─────────────────────────┴────────────────────────┤
│                                                  │
│    Detail Table (sortable, scrollable)           │
│                                                  │
└──────────────────────────────────────────────────┘
```

**Adapt the layout to the content:**
- 2-4 KPI cards at the top for headline numbers
- 1-3 charts in the middle section for trends and breakdowns
- Optional detail table at the bottom for drill-down data
- Filters in the header or sidebar depending on complexity

### 4. Build the HTML Dashboard

Generate a single self-contained HTML file using the base template below. The file includes:

**Structure (HTML):**
- Semantic HTML5 layout
- Responsive grid using CSS Grid or Flexbox
- Filter controls (dropdowns, date pickers, toggles)
- KPI cards with values and labels
- Chart containers
- Data table with sortable headers

**Styling (CSS):**
- Professional color scheme (clean whites, grays, with accent colors for data)
- Card-based layout with subtle shadows
- Consistent typography (system fonts for fast loading)
- Responsive design that works on different screen sizes
- Print-friendly styles

**Interactivity (JavaScript):**
- Chart.js for interactive charts (included via CDN)
- Filter dropdowns that update all charts and tables simultaneously
- Sortable table columns
- Hover tooltips on charts
- Number formatting (commas, currency, percentages)

**Data (embedded JSON):**
- All data embedded directly in the HTML as JavaScript variables
- No external data fetches required
- Dashboard works completely offline
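
The base template pulls Chart.js from a CDN; the library source can also be pasted into the page. A minimal build-time sketch, assuming you have already downloaded the same file the CDN URL serves and that `src` attributes use double quotes (`inlineScript` is a hypothetical helper):

```javascript
// Hypothetical build-time helper: swap a matching external script tag for an inline one
function inlineScript(html, srcFragment, code) {
    const tagPattern = /<script\b[^>]*\bsrc="([^"]*)"[^>]*><\/script>/g;

    // Keep any "</script" inside the library from closing the inline tag
    const safeCode = code.replace(/<\/script/gi, '<\\/script');

    // A replacer function avoids "$" sequences in the code being treated as patterns
    return html.replace(tagPattern, (tag, src) =>
        src.includes(srcFragment) ? `<script>${safeCode}</script>` : tag
    );
}

// Stand-in values for illustration
const page = '<script src="https://cdn.jsdelivr.net/npm/chart.js@4.5.1" crossorigin="anonymous"></script>';
const offlinePage = inlineScript(page, 'npm/chart.js@', 'var lib = "$&";');
```

Inlining makes the file larger, and each CDN script (including the date adapter) needs its own call.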

### 5. Implement Chart Types

Use Chart.js for all charts. Common dashboard chart patterns:

- **Line chart**: Time series trends
- **Bar chart**: Category comparisons
- **Doughnut chart**: Composition (fewer than 6 categories)
- **Stacked bar**: Composition over time
- **Mixed (bar + line)**: Volume with rate overlay

Use the Chart.js integration patterns below for line, bar, and doughnut charts; stacked and mixed charts are variations on the bar chart configuration.
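
For the stacked bar and mixed (bar + line) types, a minimal sketch of the configuration objects follows. The function names, the `{ label, data }` series shape, and the `yRate` axis ID are assumptions, and the rate is assumed to be in percentage points:

```javascript
// Hypothetical helper: series is an array of { label, data }
function stackedBarConfig(labels, series, colors) {
    return {
        type: 'bar',
        data: {
            labels,
            datasets: series.map((s, i) => ({
                label: s.label,
                data: s.data,
                backgroundColor: colors[i % colors.length],
            })),
        },
        options: {
            responsive: true,
            maintainAspectRatio: false,
            // Both axes are marked stacked so segments share one bar per label
            scales: {
                x: { stacked: true },
                y: { stacked: true, beginAtZero: true },
            },
        },
    };
}

// Hypothetical helper: volume as bars on the left axis, rate as a line on the right axis
function mixedConfig(labels, volume, rate, colors) {
    return {
        type: 'bar',
        data: {
            labels,
            datasets: [
                { type: 'bar', label: volume.label, data: volume.data,
                  backgroundColor: colors[0], yAxisID: 'y', order: 2 },
                // The lower order value draws the line on top of the bars
                { type: 'line', label: rate.label, data: rate.data,
                  borderColor: colors[1], backgroundColor: colors[1], yAxisID: 'yRate', order: 1 },
            ],
        },
        options: {
            responsive: true,
            maintainAspectRatio: false,
            scales: {
                y: { type: 'linear', position: 'left', beginAtZero: true },
                yRate: {
                    type: 'linear',
                    position: 'right',
                    beginAtZero: true,
                    grid: { drawOnChartArea: false }, // keep only the left axis gridlines
                    ticks: { callback: value => `${value}%` },
                },
            },
        },
    };
}
```

Pass either result to the constructor, e.g. `new Chart(ctx, mixedConfig(labels, volume, rate, COLORS))`.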

### 6. Add Interactivity

Use the filter and interactivity implementation patterns below for dropdown filters, date range filters, combined filter logic, sortable tables, and chart updates.

### 7. Save and Open

1. Save the dashboard as an HTML file with a descriptive name (e.g., `sales_dashboard.html`)
2. Open it in the user's default browser
3. Confirm it renders correctly
4. Provide instructions for updating data or customizing
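
The save and open steps can be sketched in Node.js as follows. The helper names are hypothetical, and the sketch assumes `open` on macOS, `start` via `cmd` on Windows, and `xdg-open` elsewhere:

```javascript
const fs = require('fs');
const path = require('path');
const { spawn } = require('child_process');

// Hypothetical helper: "Sales Dashboard" becomes "sales_dashboard.html"
function dashboardFilename(title) {
    const slug = title.toLowerCase().replace(/[^a-z0-9]+/g, '_').replace(/^_+|_+$/g, '');
    return `${slug || 'dashboard'}.html`;
}

// Hypothetical helper: command and arguments that open a file with its default app
function openCommand(platform, file) {
    if (platform === 'darwin') return ['open', [file]];
    // The empty argument fills the window-title slot that "start" expects
    if (platform === 'win32') return ['cmd', ['/c', 'start', '', file]];
    return ['xdg-open', [file]];
}

function saveAndOpen(title, html) {
    const file = path.resolve(dashboardFilename(title));
    fs.writeFileSync(file, html, 'utf8');

    const [command, args] = openCommand(process.platform, file);
    const child = spawn(command, args, { detached: true, stdio: 'ignore' });
    child.on('error', () => console.log(`Open this file manually: ${file}`));
    child.unref(); // let the script exit without waiting for the browser
    return file;
}
```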

---

## Base Template

Every dashboard follows this structure:

```html
<!DOCTYPE html>
<html lang="en">
<head>
    <meta charset="UTF-8">
    <meta name="viewport" content="width=device-width, initial-scale=1.0">
    <title>Dashboard Title</title>
    <script src="https://cdn.jsdelivr.net/npm/chart.js@4.5.1" integrity="sha384-jb8JQMbMoBUzgWatfe6COACi2ljcDdZQ2OxczGA3bGNeWe+6DChMTBJemed7ZnvJ" crossorigin="anonymous"></script>
    <script src="https://cdn.jsdelivr.net/npm/chartjs-adapter-date-fns@3.0.0" integrity="sha384-cVMg8E3QFwTvGCDuK+ET4PD341jF3W8nO1auiXfuZNQkzbUUiBGLsIQUE+b1mxws" crossorigin="anonymous"></script>
    <style>
        /* Dashboard styles go here */
    </style>
</head>
<body>
    <div class="dashboard-container">
        <header class="dashboard-header">
            <h1>Dashboard Title</h1>
            <div class="filters">
                <!-- Filter controls -->
            </div>
        </header>

        <section class="kpi-row">
            <!-- KPI cards -->
        </section>

        <section class="chart-row">
            <!-- Chart containers -->
        </section>

        <section class="table-section">
            <!-- Data table -->
        </section>

        <footer class="dashboard-footer">
            <span>Data as of: <span id="data-date"></span></span>
        </footer>
    </div>

    <script>
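        // Embedded data
        const DATA = [];

        // Chart palette used by the chart helpers (same values as --color-1 to --color-6).
        // Keep these as 6-digit hex: the helpers append a 2-digit alpha suffix.
        const COLORS = ['#4C72B0', '#DD8452', '#55A868', '#C44E52', '#8172B3', '#937860'];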

        // Dashboard logic
        class Dashboard {
            constructor(data) {
                this.rawData = data;
                this.filteredData = data;
                this.charts = {};
                this.init();
            }

            init() {
                this.setupFilters();
                this.renderKPIs();
                this.renderCharts();
                this.renderTable();
            }

            applyFilters() {
                // Filter logic
                this.filteredData = this.rawData.filter(row => {
                    // Apply each active filter
                    return true; // placeholder
                });
                this.renderKPIs();
                this.updateCharts();
                this.renderTable();
            }

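            // Methods for each section: fill in these stubs using the patterns below
            setupFilters() {}
            renderKPIs() {}
            renderCharts() {}
            updateCharts() {}
            renderTable() {}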
        }

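        // Replace the placeholder with the date the data was extracted
        document.getElementById('data-date').textContent = 'YYYY-MM-DD';

        const dashboard = new Dashboard(DATA);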
    </script>
</body>
</html>
```

## KPI Card Pattern

```html
<div class="kpi-card">
    <div class="kpi-label">Total Revenue</div>
    <div class="kpi-value" id="kpi-revenue">$0</div>
    <div class="kpi-change positive" id="kpi-revenue-change">+0%</div>
</div>
```

```javascript
function renderKPI(elementId, value, previousValue, format = 'number') {
    const el = document.getElementById(elementId);
    const changeEl = document.getElementById(elementId + '-change');

    // Format the value
    el.textContent = formatValue(value, format);

    // Calculate and display change
    if (previousValue && previousValue !== 0) {
        const pctChange = ((value - previousValue) / previousValue) * 100;
        const sign = pctChange >= 0 ? '+' : '';
        changeEl.textContent = `${sign}${pctChange.toFixed(1)}% vs prior period`;
        changeEl.className = `kpi-change ${pctChange >= 0 ? 'positive' : 'negative'}`;
    }
}

function formatValue(value, format) {
    switch (format) {
        case 'currency':
            if (value >= 1e6) return `$${(value / 1e6).toFixed(1)}M`;
            if (value >= 1e3) return `$${(value / 1e3).toFixed(1)}K`;
            return `$${value.toFixed(0)}`;
        case 'percent':
            return `${value.toFixed(1)}%`;
        case 'number':
            if (value >= 1e6) return `${(value / 1e6).toFixed(1)}M`;
            if (value >= 1e3) return `${(value / 1e3).toFixed(1)}K`;
            return value.toLocaleString();
        default:
            return value.toString();
    }
}
```
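
`renderKPI` needs a `previousValue` for its "vs prior period" label. A minimal sketch, assuming the prior period is the window of equal length that ends the day before the selected range and that rows carry ISO 8601 `date` strings (both helper names and the example rows are hypothetical):

```javascript
const DAY_MS = 24 * 60 * 60 * 1000;

// Hypothetical helper: equal-length window ending the day before startDate
function priorPeriod(startDate, endDate) {
    // Date-only ISO strings parse as UTC, so day arithmetic avoids DST shifts
    const start = Date.parse(startDate);
    const end = Date.parse(endDate);
    const toIso = ms => new Date(ms).toISOString().slice(0, 10);
    const priorEnd = start - DAY_MS;
    return { start: toIso(priorEnd - (end - start)), end: toIso(priorEnd) };
}

// Hypothetical helper: inclusive sum of one field over a date range
function sumInRange(rows, field, start, end) {
    return rows
        .filter(row => {
            const day = row.date.slice(0, 10);
            return day >= start && day <= end;
        })
        .reduce((total, row) => total + row[field], 0);
}

// Illustrative rows only
const kpiRows = [
    { date: '2024-01-15', revenue: 100 },
    { date: '2024-02-10', revenue: 150 },
];
const prior = priorPeriod('2024-02-01', '2024-02-29');
const currentRevenue = sumInRange(kpiRows, 'revenue', '2024-02-01', '2024-02-29');
const priorRevenue = sumInRange(kpiRows, 'revenue', prior.start, prior.end);
```

Compute the prior value from rows filtered by everything except the date range; `filteredData` has already dropped the earlier rows.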

## Chart.js Integration

### Chart Container Pattern

```html
<div class="chart-container">
    <h3 class="chart-title">Monthly Revenue Trend</h3>
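    <!-- Responsive Chart.js charts need a relatively positioned parent dedicated to the canvas -->
    <div style="position: relative; height: 300px;">
        <canvas id="revenue-chart"></canvas>
    </div>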
</div>
```

### Line Chart

```javascript
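// Requires a global COLORS array of 6-digit hex strings and formatValue() from the KPI pattern.
// Tooltips and y-axis ticks use the 'currency' format; change both for non-monetary series.
function createLineChart(canvasId, labels, datasets) {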
    const ctx = document.getElementById(canvasId).getContext('2d');
    return new Chart(ctx, {
        type: 'line',
        data: {
            labels: labels,
            datasets: datasets.map((ds, i) => ({
                label: ds.label,
                data: ds.data,
                borderColor: COLORS[i % COLORS.length],
                backgroundColor: COLORS[i % COLORS.length] + '20', // hex alpha suffix for a faint fill
                borderWidth: 2,
                fill: ds.fill || false,
                tension: 0.3,
                pointRadius: 3,
                pointHoverRadius: 6,
            }))
        },
        options: {
            responsive: true,
            maintainAspectRatio: false,
            interaction: {
                mode: 'index',
                intersect: false,
            },
            plugins: {
                legend: {
                    position: 'top',
                    labels: { usePointStyle: true, padding: 20 }
                },
                tooltip: {
                    callbacks: {
                        label: function(context) {
                            return `${context.dataset.label}: ${formatValue(context.parsed.y, 'currency')}`;
                        }
                    }
                }
            },
            scales: {
                x: {
                    grid: { display: false }
                },
                y: {
                    beginAtZero: true,
                    ticks: {
                        callback: function(value) {
                            return formatValue(value, 'currency');
                        }
                    }
                }
            }
        }
    });
}
```

### Bar Chart

```javascript
function createBarChart(canvasId, labels, data, options = {}) {
    const ctx = document.getElementById(canvasId).getContext('2d');
    const isHorizontal = options.horizontal || labels.length > 8;

    return new Chart(ctx, {
        type: 'bar',
        data: {
            labels: labels,
            datasets: [{
                label: options.label || 'Value',
                data: data,
                backgroundColor: options.colors || COLORS.map(c => c + 'CC'),
                borderColor: options.colors || COLORS,
                borderWidth: 1,
                borderRadius: 4,
            }]
        },
        options: {
            responsive: true,
            maintainAspectRatio: false,
            indexAxis: isHorizontal ? 'y' : 'x',
            plugins: {
                legend: { display: false },
                tooltip: {
                    callbacks: {
                        label: function(context) {
                            return formatValue(context.parsed[isHorizontal ? 'x' : 'y'], options.format || 'number');
                        }
                    }
                }
            },
            scales: {
                x: {
                    beginAtZero: true,
                    grid: { display: isHorizontal },
                    ticks: isHorizontal ? {
                        callback: function(value) {
                            return formatValue(value, options.format || 'number');
                        }
                    } : {}
                },
                y: {
                    beginAtZero: !isHorizontal,
                    grid: { display: !isHorizontal },
                    ticks: !isHorizontal ? {
                        callback: function(value) {
                            return formatValue(value, options.format || 'number');
                        }
                    } : {}
                }
            }
        }
    });
}
```

### Doughnut Chart

```javascript
function createDoughnutChart(canvasId, labels, data) {
    const ctx = document.getElementById(canvasId).getContext('2d');
    return new Chart(ctx, {
        type: 'doughnut',
        data: {
            labels: labels,
            datasets: [{
                data: data,
                backgroundColor: COLORS.map(c => c + 'CC'),
                borderColor: '#ffffff',
                borderWidth: 2,
            }]
        },
        options: {
            responsive: true,
            maintainAspectRatio: false,
            cutout: '60%',
            plugins: {
                legend: {
                    position: 'right',
                    labels: { usePointStyle: true, padding: 15 }
                },
                tooltip: {
                    callbacks: {
                        label: function(context) {
                            const total = context.dataset.data.reduce((a, b) => a + b, 0);
                            const pct = ((context.parsed / total) * 100).toFixed(1);
                            return `${context.label}: ${formatValue(context.parsed, 'number')} (${pct}%)`;
                        }
                    }
                }
            }
        }
    });
}
```

### Updating Charts on Filter Change

```javascript
function updateChart(chart, newLabels, newData) {
    chart.data.labels = newLabels;

    if (Array.isArray(newData[0])) {
        // Multiple datasets
        newData.forEach((data, i) => {
            chart.data.datasets[i].data = data;
        });
    } else {
        chart.data.datasets[0].data = newData;
    }

    chart.update('none'); // 'none' disables animation for instant update
}
```
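
`updateChart` expects labels and values that are already aggregated. A minimal sketch of deriving them from the filtered rows, assuming a string key field and a numeric value field (`sumBy` and the example rows are hypothetical):

```javascript
// Hypothetical helper: total valueField per distinct keyField, with labels sorted alphabetically
function sumBy(rows, keyField, valueField) {
    const totals = new Map();
    for (const row of rows) {
        const key = row[keyField];
        totals.set(key, (totals.get(key) ?? 0) + row[valueField]);
    }
    const labels = [...totals.keys()].sort();
    return { labels, values: labels.map(label => totals.get(label)) };
}

// Illustrative rows only
const byRegion = sumBy(
    [
        { region: 'West', revenue: 100 },
        { region: 'East', revenue: 40 },
        { region: 'West', revenue: 60 },
    ],
    'region',
    'revenue'
);
```

Inside `updateCharts()`, call `sumBy(this.filteredData, 'region', 'revenue')` and pass the result to `updateChart`. A stable label order keeps bars from swapping positions as filters change.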

## Filter and Interactivity Implementation

### Dropdown Filter

```html
<div class="filter-group">
    <label for="filter-region">Region</label>
    <select id="filter-region" onchange="dashboard.applyFilters()">
        <option value="all">All Regions</option>
    </select>
</div>
```

```javascript
function populateFilter(selectId, data, field) {
    const select = document.getElementById(selectId);
    const values = [...new Set(data.map(d => d[field]))].sort();

    // Keep the "All" option, add unique values
    values.forEach(val => {
        const option = document.createElement('option');
        option.value = val;
        option.textContent = val;
        select.appendChild(option);
    });
}

// Select values are always strings: compare numeric fields with String(row[field])
function getFilterValue(selectId) {
    const val = document.getElementById(selectId).value;
    return val === 'all' ? null : val;
}
```

### Date Range Filter

```html
<div class="filter-group">
    <label for="filter-date-start">Date Range</label>
    <input type="date" id="filter-date-start" onchange="dashboard.applyFilters()">
    <span>to</span>
    <input type="date" id="filter-date-end" aria-label="End date" onchange="dashboard.applyFilters()">
</div>
```

```javascript
function filterByDateRange(data, dateField, startDate, endDate) {
    return data.filter(row => {
        const rowDate = new Date(row[dateField]);
        if (startDate && rowDate < new Date(startDate)) return false;
        if (endDate && rowDate > new Date(endDate)) return false;
        return true;
    });
}
```

### Combined Filter Logic

```javascript
applyFilters() {
    const region = getFilterValue('filter-region');
    const category = getFilterValue('filter-category');
    const startDate = document.getElementById('filter-date-start').value;
    const endDate = document.getElementById('filter-date-end').value;

    this.filteredData = this.rawData.filter(row => {
        if (region && row.region !== region) return false;
        if (category && row.category !== category) return false;
        if (startDate && row.date < startDate) return false;
        if (endDate && row.date > endDate) return false;
        return true;
    });

    this.renderKPIs();
    this.updateCharts();
    this.renderTable();
}
```

### Sortable Table

```javascript
function renderTable(containerId, data, columns) {
    const container = document.getElementById(containerId);
    let sortCol = null;
    let sortDir = 'desc';

    function render(sortedData) {
        let html = '<table class="data-table">';

        // Header
        html += '<thead><tr>';
        columns.forEach(col => {
            const arrow = sortCol === col.field
                ? (sortDir === 'asc' ? ' ▲' : ' ▼')
                : '';
            html += `<th onclick="sortTable('${col.field}')" style="cursor:pointer">${col.label}${arrow}</th>`;
        });
        html += '</tr></thead>';

        // Body
        html += '<tbody>';
        sortedData.forEach(row => {
            html += '<tr>';
            columns.forEach(col => {
                const value = col.format ? formatValue(row[col.field], col.format) : row[col.field];
                html += `<td>${value}</td>`;
            });
            html += '</tr>';
        });
        html += '</tbody></table>';

        container.innerHTML = html;
    }

    window.sortTable = function(field) {
        if (sortCol === field) {
            sortDir = sortDir === 'asc' ? 'desc' : 'asc';
        } else {
            sortCol = field;
            sortDir = 'desc';
        }
        const sorted = [...data].sort((a, b) => {
            const aVal = a[field], bVal = b[field];
            const cmp = aVal < bVal ? -1 : aVal > bVal ? 1 : 0;
            return sortDir === 'asc' ? cmp : -cmp;
        });
        render(sorted);
    };

    render(data);
}
```

## CSS Styling for Dashboards

### Color System

```css
:root {
    /* Background layers */
    --bg-primary: #f8f9fa;
    --bg-card: #ffffff;
    --bg-header: #1a1a2e;

    /* Text */
    --text-primary: #212529;
    --text-secondary: #6c757d;
    --text-on-dark: #ffffff;

    /* Accent colors for data */
    --color-1: #4C72B0;
    --color-2: #DD8452;
    --color-3: #55A868;
    --color-4: #C44E52;
    --color-5: #8172B3;
    --color-6: #937860;

    /* Status colors */
    --positive: #28a745;
    --negative: #dc3545;
    --neutral: #6c757d;

    /* Spacing */
    --gap: 16px;
    --radius: 8px;
}
```
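
The chart helpers read colors from a JavaScript `COLORS` array. As an alternative to hard-coding that array, it can be read from the CSS variables so the palette lives in one place. A minimal sketch, assuming the variables stay 6-digit hex (`readPalette` is a hypothetical helper):

```javascript
// Hypothetical helper: collect --color-1 through --color-<count> from a computed style
function readPalette(style, count = 6) {
    return Array.from({ length: count }, (_, i) =>
        style.getPropertyValue(`--color-${i + 1}`).trim()
    ).filter(Boolean); // drop variables that are not defined
}
```

In the page, use `const COLORS = readPalette(getComputedStyle(document.documentElement));` before creating any charts.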

### Layout

```css
* {
    margin: 0;
    padding: 0;
    box-sizing: border-box;
}

body {
    font-family: -apple-system, BlinkMacSystemFont, 'Segoe UI', Roboto, sans-serif;
    background: var(--bg-primary);
    color: var(--text-primary);
    line-height: 1.5;
}

.dashboard-container {
    max-width: 1400px;
    margin: 0 auto;
    padding: var(--gap);
}

.dashboard-header {
    background: var(--bg-header);
    color: var(--text-on-dark);
    padding: 20px 24px;
    border-radius: var(--radius);
    margin-bottom: var(--gap);
    display: flex;
    justify-content: space-between;
    align-items: center;
    flex-wrap: wrap;
    gap: 12px;
}

.dashboard-header h1 {
    font-size: 20px;
    font-weight: 600;
}
```

### KPI Cards

```css
.kpi-row {
    display: grid;
    grid-template-columns: repeat(auto-fit, minmax(200px, 1fr));
    gap: var(--gap);
    margin-bottom: var(--gap);
}

.kpi-card {
    background: var(--bg-card);
    border-radius: var(--radius);
    padding: 20px 24px;
    box-shadow: 0 1px 3px rgba(0, 0, 0, 0.08);
}

.kpi-label {
    font-size: 13px;
    color: var(--text-secondary);
    text-transform: uppercase;
    letter-spacing: 0.5px;
    margin-bottom: 4px;
}

.kpi-value {
    font-size: 28px;
    font-weight: 700;
    color: var(--text-primary);
    margin-bottom: 4px;
}

.kpi-change {
    font-size: 13px;
    font-weight: 500;
}

.kpi-change.positive { color: var(--positive); }
.kpi-change.negative { color: var(--negative); }
```

### Chart Containers

```css
.chart-row {
    display: grid;
    grid-template-columns: repeat(auto-fit, minmax(400px, 1fr));
    gap: var(--gap);
    margin-bottom: var(--gap);
}

.chart-container {
    background: var(--bg-card);
    border-radius: var(--radius);
    padding: 20px 24px;
    box-shadow: 0 1px 3px rgba(0, 0, 0, 0.08);
}

.chart-container h3 {
    font-size: 14px;
    font-weight: 600;
    color: var(--text-primary);
    margin-bottom: 16px;
}

.chart-container canvas {
    max-height: 300px;
}
```

### Filters

```css
.filters {
    display: flex;
    gap: 12px;
    align-items: center;
    flex-wrap: wrap;
}

.filter-group {
    display: flex;
    align-items: center;
    gap: 6px;
}

.filter-group label {
    font-size: 12px;
    color: rgba(255, 255, 255, 0.7);
}

.filter-group select,
.filter-group input[type="date"] {
    padding: 6px 10px;
    border: 1px solid rgba(255, 255, 255, 0.2);
    border-radius: 4px;
    background: rgba(255, 255, 255, 0.1);
    color: var(--text-on-dark);
    font-size: 13px;
}

.filter-group select option {
    background: var(--bg-header);
    color: var(--text-on-dark);
}
```

### Data Table

```css
.table-section {
    background: var(--bg-card);
    border-radius: var(--radius);
    padding: 20px 24px;
    box-shadow: 0 1px 3px rgba(0, 0, 0, 0.08);
    overflow-x: auto;
}

.data-table {
    width: 100%;
    border-collapse: collapse;
    font-size: 13px;
}

.data-table thead th {
    text-align: left;
    padding: 10px 12px;
    border-bottom: 2px solid #dee2e6;
    color: var(--text-secondary);
    font-weight: 600;
    font-size: 12px;
    text-transform: uppercase;
    letter-spacing: 0.5px;
    white-space: nowrap;
    user-select: none;
}

.data-table thead th:hover {
    color: var(--text-primary);
    background: #f8f9fa;
}

.data-table tbody td {
    padding: 10px 12px;
    border-bottom: 1px solid #f0f0f0;
}

.data-table tbody tr:hover {
    background: #f8f9fa;
}

.data-table tbody tr:last-child td {
    border-bottom: none;
}
```

### Responsive Design

```css
@media (max-width: 768px) {
    .dashboard-header {
        flex-direction: column;
        align-items: flex-start;
    }

    .kpi-row {
        grid-template-columns: repeat(2, 1fr);
    }

    .chart-row {
        grid-template-columns: 1fr;
    }

    .filters {
        flex-direction: column;
        align-items: flex-start;
    }
}

@media print {
    body { background: white; }
    .dashboard-container { max-width: none; }
    .filters { display: none; }
    .chart-container { break-inside: avoid; }
    .kpi-card { border: 1px solid #dee2e6; box-shadow: none; }
}
```

## Performance Considerations for Large Datasets

### Data Size Guidelines

| Data Size | Approach |
|---|---|
| <1,000 rows | Embed directly in HTML. Full interactivity. |
| 1,000 - 10,000 rows | Embed in HTML. May need to pre-aggregate for charts. |
| 10,000 - 100,000 rows | Pre-aggregate before embedding (e.g., in the warehouse query). Embed only aggregated data. |
| >100,000 rows | Not suitable for a client-side dashboard. Use a BI tool or paginate. |

### Pre-Aggregation Pattern

Aggregate before embedding instead of shipping raw rows and aggregating them in the browser:

```javascript
// DON'T: embed 50,000 raw rows
const RAW_DATA = [/* 50,000 rows */];

// DO: pre-aggregate before embedding
const CHART_DATA = {
    monthly_revenue: [
        { month: '2024-01', revenue: 150000, orders: 1200 },
        { month: '2024-02', revenue: 165000, orders: 1350 },
        // ... 12 rows instead of 50,000
    ],
    top_products: [
        { product: 'Widget A', revenue: 45000 },
        // ... 10 rows
    ],
    kpis: {
        total_revenue: 1980000,
        total_orders: 15600,
        avg_order_value: 127,
    }
};
```
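
A minimal build-time sketch that produces the `CHART_DATA` shape, assuming one row per order with ISO `date`, `product`, and `revenue` fields (`preAggregate` and the example orders are hypothetical):

```javascript
// Hypothetical helper: collapse order rows into the CHART_DATA structure
function preAggregate(orders, topN = 10) {
    const months = new Map();
    const products = new Map();
    let totalRevenue = 0;

    for (const { date, product, revenue } of orders) {
        const month = date.slice(0, 7); // YYYY-MM
        const bucket = months.get(month) ?? { month, revenue: 0, orders: 0 };
        bucket.revenue += revenue;
        bucket.orders += 1;
        months.set(month, bucket);

        products.set(product, (products.get(product) ?? 0) + revenue);
        totalRevenue += revenue;
    }

    return {
        monthly_revenue: [...months.values()].sort((a, b) => a.month.localeCompare(b.month)),
        top_products: [...products]
            .map(([product, revenue]) => ({ product, revenue }))
            .sort((a, b) => b.revenue - a.revenue)
            .slice(0, topN),
        kpis: {
            total_revenue: totalRevenue,
            total_orders: orders.length,
            avg_order_value: orders.length ? Math.round(totalRevenue / orders.length) : 0,
        },
    };
}

// Illustrative orders only
const aggregated = preAggregate([
    { date: '2024-02-03', product: 'Widget A', revenue: 300 },
    { date: '2024-01-10', product: 'Widget B', revenue: 100 },
    { date: '2024-01-20', product: 'Widget A', revenue: 200 },
]);
```

Aggregating away a column also removes the ability to filter on it, so keep every filter dimension (such as region) in the grouping key.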

### Chart Performance

- Limit line charts to <500 data points per series (downsample if needed)
- Limit bar charts to <50 categories
- For scatter plots, cap at 1,000 points (use sampling for larger datasets)
- Disable animations for dashboards with many charts: `animation: false` in Chart.js options
- Call `chart.update('none')` instead of `chart.update()` on the chart instance for filter-triggered updates, which skips the animation
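
The point limits above can be enforced before data reaches the chart. A minimal sketch using bucket averaging for line series and every-nth sampling for scatter points (both techniques and helper names are choices made for illustration):

```javascript
// Hypothetical helper: average consecutive values into at most maxPoints buckets
function downsampleByMean(labels, values, maxPoints = 499) {
    if (values.length <= maxPoints) return { labels, values };

    const size = Math.ceil(values.length / maxPoints);
    const outLabels = [];
    const outValues = [];
    for (let i = 0; i < values.length; i += size) {
        const bucket = values.slice(i, i + size);
        outLabels.push(labels[i]); // label each bucket by its first point
        outValues.push(bucket.reduce((sum, v) => sum + v, 0) / bucket.length);
    }
    return { labels: outLabels, values: outValues };
}

// Hypothetical helper: keep every nth point so at most maxPoints remain
function sampleEvenly(points, maxPoints = 1000) {
    const step = Math.max(1, Math.ceil(points.length / maxPoints));
    return points.filter((_, i) => i % step === 0);
}

const reduced = downsampleByMean(['a', 'b', 'c', 'd', 'e', 'f'], [1, 2, 3, 4, 5, 6], 3);
```

Averaging flattens spikes, so keep each bucket's minimum and maximum instead when outliers matter.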

### DOM Performance

- Limit data tables to 100-200 visible rows and paginate beyond that
- Use `requestAnimationFrame` for coordinated chart updates
- Avoid rebuilding the entire DOM on filter change -- update only changed elements

```javascript
// Efficient table pagination
function renderTablePage(data, page, pageSize = 50) {
    const start = page * pageSize;
    const end = Math.min(start + pageSize, data.length);
    const pageData = data.slice(start, end);
    // Render only pageData
    // Show pagination controls: "Showing 1-50 of 2,340"
}
```
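
For the `requestAnimationFrame` guideline, a minimal sketch that collapses several filter events into one redraw per frame. `createFrameScheduler` is a hypothetical helper, and its second parameter exists only so it can run outside a browser:

```javascript
// Hypothetical helper: run callback at most once per animation frame
function createFrameScheduler(callback, requestFrame = requestAnimationFrame) {
    let pending = false;
    return () => {
        if (pending) return; // a redraw is already queued for the next frame
        pending = true;
        requestFrame(() => {
            pending = false;
            callback();
        });
    };
}
```

In the page, create it once with `const scheduleUpdate = createFrameScheduler(() => dashboard.applyFilters());` and call `scheduleUpdate()` from the filter handlers.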

## Examples

```
/build-dashboard Monthly sales dashboard with revenue trend, top products, and regional breakdown. Data is in the orders table.
```

```
/build-dashboard Here's our support ticket data [pastes CSV]. Build a dashboard showing volume by priority, response time trends, and resolution rates.
```

```
/build-dashboard Create a template executive dashboard for a SaaS company showing MRR, churn, new customers, and NPS. Use sample data.
```

## Tips

- Dashboards are fully self-contained HTML files -- share them with anyone by sending the file
- For real-time dashboards, consider connecting to a BI tool instead. These dashboards are point-in-time snapshots
- Request "dark mode" or "presentation mode" for different styling
- You can request a specific color scheme to match your brand
