---
name: create-viz
description: Create publication-quality visualizations with Python. Use when turning query results or a DataFrame into a chart, selecting the right chart type for a trend or comparison, generating a plot for a report or presentation, or needing an interactive chart with hover and zoom.
argument-hint: "<data source> [chart type]"
---

# /create-viz - Create Visualizations

> If you see unfamiliar placeholders or need to check which tools are connected, see [CONNECTORS.md](../../CONNECTORS.md).

Create publication-quality data visualizations in Python, applying best practices for clarity, accuracy, and design.

## Usage

```
/create-viz <data source> [chart type] [additional instructions]
```

## Workflow

### 1. Understand the Request

Determine:

- **Data source**: Query results, pasted data, CSV/Excel file, or data to be queried
- **Chart type**: Explicitly requested, or left for you to recommend
- **Purpose**: Exploration, presentation, report, dashboard component
- **Audience**: Technical team, executives, external stakeholders

### 2. Get the Data

**If a data warehouse is connected and the data needs querying:**
1. Write and execute the query
2. Load results into a pandas DataFrame

**If data is pasted or uploaded:**
1. Parse the data into a pandas DataFrame
2. Clean and prepare as needed (type conversions, null handling)

**If data is from a previous analysis in the conversation:**
1. Reuse the existing data instead of querying or parsing it again
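
Pasted data often arrives with numbers stored as text. A minimal sketch of the parse-and-clean step, assuming CSV input; the column names (`month`, `revenue`, `growth`) and values are hypothetical placeholders:

```python
import io

import pandas as pd

# Hypothetical pasted input: columns and values are placeholders
pasted = """month,revenue,growth
2024-01,"$1,200",5%
2024-02,"$1,350",
2024-03,n/a,3%
"""

df = pd.read_csv(io.StringIO(pasted))

# Type conversions: parse dates, strip currency and percent symbols
df["month"] = pd.to_datetime(df["month"], format="%Y-%m")
df["revenue"] = pd.to_numeric(
    df["revenue"].str.replace(r"[$,]", "", regex=True), errors="coerce"
)
df["growth"] = pd.to_numeric(df["growth"].str.rstrip("%"), errors="coerce") / 100

# Null handling: count gaps first, then drop only rows missing the plotted value
null_counts = df.isna().sum()
df = df.dropna(subset=["revenue"])
```

Counting nulls before dropping rows lets you tell the user what was excluded from the chart.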

### 3. Select Chart Type

If the user didn't specify a chart type, recommend one based on the data and question:

| Data Relationship | Recommended Chart |
|---|---|
| Trend over time | Line chart |
| Comparison across categories | Bar chart (horizontal if many categories) |
| Part-to-whole composition | Stacked bar or area chart (use a pie chart only with fewer than 6 categories) |
| Distribution of values | Histogram or box plot |
| Correlation between two variables | Scatter plot |
| Two-variable comparison over time | Dual-axis line or grouped bar |
| Geographic data | Choropleth map |
| Ranking | Horizontal bar chart |
| Flow or process | Sankey diagram |
| Matrix of relationships | Heatmap |

When you recommend a chart type, briefly explain why it fits the data.
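
Some rows of the table can be inferred from column types alone. A rough sketch of that first pass, assuming `x` is the dimension and `y` the measure; `recommend_chart` and the cutoff of 8 for "many categories" are hypothetical:

```python
import pandas as pd
from pandas.api.types import is_datetime64_any_dtype, is_numeric_dtype


def recommend_chart(df, x, y=None, many_categories=8):
    """Hypothetical helper: suggest a starting chart type from column dtypes."""
    if y is None:
        # One column: show its distribution, or count its categories
        return "histogram" if is_numeric_dtype(df[x]) else "bar chart"
    if not is_numeric_dtype(df[y]):
        # No numeric measure: cross-tabulate counts into a matrix
        return "heatmap"
    if is_datetime64_any_dtype(df[x]):
        return "line chart"
    if is_numeric_dtype(df[x]):
        return "scatter plot"
    # Categorical x; the cutoff of 8 is an assumption
    if df[x].nunique() > many_categories:
        return "horizontal bar chart"
    return "bar chart"


# Placeholder data
df = pd.DataFrame({
    "month": pd.date_range("2024-01-01", periods=3, freq="MS"),
    "region": ["North", "South", "East"],
    "revenue": [120, 135, 150],
})
suggestion = recommend_chart(df, "month", "revenue")
```

Composition, ranking, geography, and flow depend on the question being asked rather than on dtypes, so they still need judgment.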

### 4. Generate the Visualization

Write Python code using one of these libraries based on the need:

- **matplotlib + seaborn**: Best for static, publication-quality charts. Default choice.
- **plotly**: Best for interactive charts or when the user requests interactivity.

**Code requirements:**

```python
import matplotlib.pyplot as plt
import seaborn as sns
import pandas as pd

# Set professional style
plt.style.use('seaborn-v0_8-whitegrid')
sns.set_palette("husl")

# Create figure with appropriate size
fig, ax = plt.subplots(figsize=(10, 6))

# [chart-specific code]

# Always include:
ax.set_title('Clear, Descriptive Title', fontsize=14, fontweight='bold')
ax.set_xlabel('X-Axis Label', fontsize=11)
ax.set_ylabel('Y-Axis Label', fontsize=11)

# Format numbers appropriately
# - Percentages: '45.2%' not '0.452'
# - Currency: '$1.2M' not '1200000'
# - Large numbers: '2.3K' or '1.5M' not '2300' or '1500000'

# Remove chart junk
ax.spines['top'].set_visible(False)
ax.spines['right'].set_visible(False)

# Save before show(): once the window closes, plt.savefig() would write a blank figure
plt.tight_layout()
plt.savefig('chart_name.png', dpi=150, bbox_inches='tight')
plt.show()
```
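
The number-format comments in the template can be applied through axis formatters. A minimal sketch; the `compact` helper and the plotted values are hypothetical:

```python
import matplotlib.pyplot as plt
from matplotlib.ticker import FuncFormatter, PercentFormatter


def compact(value, prefix=""):
    """Hypothetical helper: abbreviate large numbers with K/M/B suffixes."""
    sign = "-" if value < 0 else ""
    magnitude = abs(value)
    for threshold, suffix in ((1e9, "B"), (1e6, "M"), (1e3, "K")):
        if magnitude >= threshold:
            return f"{sign}{prefix}{magnitude / threshold:.1f}{suffix}"
    return f"{sign}{prefix}{magnitude:,.0f}"


fig, (ax_rev, ax_rate) = plt.subplots(1, 2, figsize=(10, 4))

# Currency: FuncFormatter passes (value, position); position is unused here
ax_rev.bar(["A", "B"], [1_200_000, 800_000])  # placeholder values
ax_rev.yaxis.set_major_formatter(FuncFormatter(lambda v, _: compact(v, "$")))

# Percentages: xmax=1 treats the data as fractions
ax_rate.bar(["A", "B"], [0.452, 0.310])  # placeholder values
ax_rate.yaxis.set_major_formatter(PercentFormatter(xmax=1, decimals=1))
```

Formatting the ticks rather than the data keeps the underlying values numeric, so sorting and scaling still work.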

### 5. Apply Design Best Practices

**Color:**
- Use a consistent, colorblind-friendly palette
- Use color meaningfully (not decoratively)
- Highlight the key data point or trend with a contrasting color
- Grey out less important reference data
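
One way to apply the highlight-and-grey pattern, assuming hypothetical regional series and an Okabe-Ito blue as the contrasting color:

```python
import matplotlib.pyplot as plt

# Placeholder data: names and values are illustrative only
months = ["Jan", "Feb", "Mar", "Apr"]
series = {
    "North": [10, 14, 19, 25],
    "South": [12, 12, 13, 14],
    "East": [9, 10, 10, 11],
}
focus = "North"

HIGHLIGHT = "#0072B2"  # assumption: blue from the Okabe-Ito palette
MUTED = "#999999"      # assumption: grey for reference series

x = list(range(len(months)))
fig, ax = plt.subplots(figsize=(10, 6))
for name, values in series.items():
    is_focus = name == focus
    color = HIGHLIGHT if is_focus else MUTED
    ax.plot(x, values, label=name, color=color,
            linewidth=3 if is_focus else 1.5,
            zorder=3 if is_focus else 2)  # draw the focus series on top
    # Label each line at its end; a legend can't tell grey lines apart
    ax.annotate(name, (x[-1], values[-1]), xytext=(6, 0),
                textcoords="offset points", va="center", color=color)
ax.set_xticks(x, labels=months)
```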

**Typography:**
- Descriptive title that states the insight, not just the metric (e.g., "Revenue grew 23% YoY" not "Revenue by Month")
- Readable axis labels (not rotated 90 degrees if avoidable)
- Data labels on key points when they add clarity
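
Computing an insight title from the data keeps it from drifting out of sync with the chart. A small sketch; `yoy_title` and the inputs are hypothetical, and it assumes a positive prior-year value:

```python
def yoy_title(metric, current, prior):
    """Hypothetical helper: state the year-over-year change as a title."""
    if prior <= 0:
        # Percent change is undefined or misleading without a positive base
        raise ValueError("prior must be positive")
    change = (current - prior) / prior
    pct = f"{abs(change):.0%}"
    if pct == "0%":
        return f"{metric} was flat YoY"
    verb = "grew" if change > 0 else "fell"
    return f"{metric} {verb} {pct} YoY"


# Placeholder totals; pass the result to ax.set_title()
title = yoy_title("Revenue", 1_230_000, 1_000_000)  # 'Revenue grew 23% YoY'
```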

**Layout:**
- Enough whitespace and margin that labels don't overlap or get clipped
- Legend placement that doesn't obscure data
- Categories sorted by value (not alphabetically) unless there's a natural order, such as months or weekdays
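
The sorting rule could be handled as in this sketch of a ranked horizontal bar chart; `order_rows`, the column names, and the scores are hypothetical:

```python
import matplotlib.pyplot as plt
import pandas as pd


def order_rows(df, label, value, natural_order=None):
    """Hypothetical helper: sort by value unless a natural order is given."""
    if natural_order is None:
        return df.sort_values(value, ascending=False)
    position = {name: i for i, name in enumerate(natural_order)}
    return df.sort_values(label, key=lambda col: col.map(position))


# Placeholder data
df = pd.DataFrame({"product": ["Alpha", "Beta", "Gamma"], "score": [31, 58, 44]})
ranked = order_rows(df, "product", "score")

fig, ax = plt.subplots(figsize=(10, 6))
bars = ax.barh(ranked["product"], ranked["score"])
ax.invert_yaxis()              # barh draws the first row at the bottom; flip it to the top
ax.bar_label(bars, padding=3)  # value label at the end of each bar
ax.margins(x=0.1)              # leave room so the labels aren't clipped
```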

**Accuracy:**
- Value axis starts at zero for bar charts (the x-axis for horizontal bars)
- No axis breaks unless they are clearly marked
- Consistent scales when comparing panels
- Appropriate precision (don't show 10 decimal places)
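
A minimal sketch of a zero baseline, a shared scale, and limited precision across two panels, assuming non-negative values; the panel names and numbers are placeholders:

```python
import matplotlib.pyplot as plt

# Placeholder data
quarters = ["Q1", "Q2", "Q3", "Q4"]
panels = {
    "Region A": [41.237, 43.918, 44.502, 47.163],
    "Region B": [82.004, 80.651, 85.349, 88.772],
}

# sharey=True puts both panels on one scale so bar heights are comparable
fig, axes = plt.subplots(1, 2, figsize=(10, 4), sharey=True)
for ax, (name, values) in zip(axes, panels.items()):
    bars = ax.bar(quarters, values)
    ax.bar_label(bars, fmt="%.1f")  # one decimal place
    ax.set_title(name)

# Assumption: no negative values. Setting this once applies to both shared axes.
axes[0].set_ylim(bottom=0)
```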

### 6. Save and Present

1. Save the chart as a PNG file with a descriptive name
2. Display the chart to the user
3. Provide the code used so they can modify it
4. Suggest variations (different chart type, different grouping, zoomed time range)
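
The save step might derive the filename from a short description of the chart. A minimal sketch; `save_chart` and the underscore naming scheme are hypothetical:

```python
import re
from pathlib import Path

import matplotlib.pyplot as plt


def save_chart(fig, description, out_dir="."):
    """Hypothetical helper: save a figure as a PNG named after its description."""
    # Collapse anything that isn't a letter or digit into a single underscore
    slug = re.sub(r"[^a-z0-9]+", "_", description.lower()).strip("_")
    path = Path(out_dir) / f"{slug}.png"
    fig.savefig(path, dpi=150, bbox_inches="tight")
    return path


fig, ax = plt.subplots(figsize=(10, 6))
ax.plot([1, 2, 3], [4, 6, 9])  # placeholder data
path = save_chart(fig, "Monthly revenue (last 12 months)")
```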

## Examples

```
/create-viz Show monthly revenue for the last 12 months as a line chart with the trend highlighted
```

```
/create-viz Here's our NPS data by product: [pastes data]. Create a horizontal bar chart ranking products by score.
```

```
/create-viz Query the orders table and create a heatmap of order volume by day-of-week and hour
```
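
For the heatmap request, the generated code might look like this sketch. It assumes the query returns one row per order with a hypothetical `created_at` timestamp; the rows here are placeholders:

```python
import matplotlib.pyplot as plt
import pandas as pd
import seaborn as sns

# Placeholder for the query result; `created_at` is an assumed column name
orders = pd.DataFrame({"created_at": pd.to_datetime([
    "2024-01-01 09:15", "2024-01-01 09:40", "2024-01-02 14:05", "2024-01-06 20:30",
])})
orders["day"] = orders["created_at"].dt.day_name()
orders["hour"] = orders["created_at"].dt.hour

# Count orders per cell, then reindex so weekdays keep their natural order
# and empty slots show as zero instead of disappearing
days = ["Monday", "Tuesday", "Wednesday", "Thursday", "Friday", "Saturday", "Sunday"]
volume = pd.crosstab(orders["day"], orders["hour"]).reindex(
    index=days, columns=range(24), fill_value=0
)

fig, ax = plt.subplots(figsize=(12, 5))
sns.heatmap(volume, cmap="Blues", cbar_kws={"label": "Orders"}, ax=ax)
ax.set_xlabel("Hour of day")
ax.set_ylabel("Day of week")
```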

## Tips

- If you want interactive charts (hover, zoom, filter), mention "interactive" and Claude will use plotly
- Specify "presentation" if you need larger fonts and higher contrast
- You can request multiple charts at once (e.g., "create a 2x2 grid of charts showing...")
- Charts are saved to your current directory as PNG files
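
A request combining "presentation" with a 2x2 grid could be handled roughly as follows; the font sizes, colors, data, and filename are all assumptions:

```python
import matplotlib.pyplot as plt

# Assumed presentation settings: larger fonts, heavier lines, darker text
PRESENTATION = {
    "font.size": 16,
    "axes.titlesize": 20,
    "axes.labelsize": 16,
    "lines.linewidth": 3,
    "text.color": "black",
    "axes.labelcolor": "black",
    "axes.edgecolor": "black",
}

# Placeholder data, one series per panel
panels = {"North": [3, 5, 8], "South": [4, 4, 6], "East": [2, 3, 3], "West": [5, 6, 9]}

# rc_context applies the settings only inside this block, so build and save here
with plt.rc_context(PRESENTATION):
    fig, axes = plt.subplots(2, 2, figsize=(14, 9), sharey=True, constrained_layout=True)
    for ax, (name, values) in zip(axes.flat, panels.items()):
        ax.plot([1, 2, 3], values)
        ax.set_title(name)
    fig.savefig("regional_trends_grid.png", dpi=150)
```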
