---
name: data-context-extractor
description: >
  Generate or improve a company-specific data analysis skill by extracting tribal knowledge from analysts.

  BOOTSTRAP MODE - Triggers: "Create a data context skill", "Set up data analysis for our warehouse",
  "Help me create a skill for our database", "Generate a data skill for [company]"
  → Discovers schemas, asks key questions, generates initial skill with reference files

  ITERATION MODE - Triggers: "Add context about [domain]", "The skill needs more info about [topic]",
  "Update the data skill with [metrics/tables/terminology]", "Improve the [domain] reference"
  → Loads existing skill, asks targeted questions, appends/updates reference files

  Use when data analysts want Claude to understand their company's specific data warehouse,
  terminology, metrics definitions, and common query patterns.
---

# Data Context Extractor

A meta-skill that extracts company-specific data knowledge from analysts and generates tailored data analysis skills.

## How It Works

This skill has two modes:

1. **Bootstrap Mode**: Create a new data analysis skill from scratch
2. **Iteration Mode**: Improve an existing skill by adding or updating domain-specific reference files

---

## Bootstrap Mode

Use when: The user wants to create a new data context skill for their warehouse.

### Phase 1: Database Connection & Discovery

**Step 1: Identify the database type**

Ask: "What data warehouse are you using?"

Common options:
- **BigQuery**
- **Snowflake**
- **PostgreSQL/Redshift**
- **Databricks**

Use `~~data warehouse` tools (query and schema) to connect. If it is unclear which tools apply, check the MCP tools available in the current session.

**Step 2: Explore the schema**

Use `~~data warehouse` schema tools to:
1. List available datasets/schemas
2. Identify the most important tables (ask the user: "Which 3-5 tables do analysts query most often?")
3. Pull schema details for those key tables

Sample exploration queries by dialect:
```sql
-- BigQuery: List datasets
SELECT schema_name FROM INFORMATION_SCHEMA.SCHEMATA

-- BigQuery: List tables in a dataset
SELECT table_name FROM `project.dataset.INFORMATION_SCHEMA.TABLES`

-- Snowflake: List schemas
SHOW SCHEMAS IN DATABASE my_database

-- Snowflake: List tables
SHOW TABLES IN SCHEMA my_schema
```
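
The discovery flow (list tables, then pull details only for the key ones) can be sketched as follows. This is a minimal sketch that swaps in an in-memory SQLite database for the warehouse; the helper names and the `users`/`accounts` tables are hypothetical.

```python
import sqlite3


def list_tables(conn):
    """Hypothetical helper: sqlite_master stands in for INFORMATION_SCHEMA.TABLES."""
    rows = conn.execute(
        "SELECT name FROM sqlite_master WHERE type = 'table' ORDER BY name"
    )
    return [name for (name,) in rows]


def describe_tables(conn, key_tables):
    """Hypothetical helper: map each key table to its (column, type) pairs."""
    details = {}
    for table in key_tables:
        # PRAGMA table_info rows are (cid, name, type, notnull, default, pk).
        rows = conn.execute(f'PRAGMA table_info("{table}")').fetchall()
        details[table] = [(row[1], row[2]) for row in rows]
    return details


# Assumed toy schema, for illustration only.
conn = sqlite3.connect(":memory:")
conn.execute("CREATE TABLE users (user_id INTEGER, email TEXT)")
conn.execute("CREATE TABLE accounts (account_id INTEGER, name TEXT)")

tables = list_tables(conn)
details = describe_tables(conn, ["users"])  # the tables the analyst named
print(tables, details)
```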

### Phase 2: Core Questions (Ask These)

After schema discovery, ask these questions conversationally (not all at once):

**Entity Disambiguation (Critical)**
> "When people here say 'user' or 'customer', what exactly do they mean? Are there different types?"

Listen for:
- Multiple entity types (user vs account vs organization)
- Relationships between them (1:1, 1:many, many:many)
- Which ID fields link them together
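
A stated relationship can be checked against the data by measuring fan-out in both directions. The sketch below assumes a hypothetical `memberships` table linking two ID columns and uses SQLite in place of the warehouse; it only reports what the current rows show, not what the schema permits.

```python
import sqlite3


def cardinality(conn, table, left, right):
    """Hypothetical helper: label the observed left:right relationship."""

    def max_fanout(group_col, counted_col):
        # Largest number of distinct counted_col values for one group_col value.
        sql = f"""
            SELECT MAX(n) FROM (
                SELECT COUNT(DISTINCT {counted_col}) AS n
                FROM {table}
                WHERE {group_col} IS NOT NULL AND {counted_col} IS NOT NULL
                GROUP BY {group_col}
            )
        """
        return conn.execute(sql).fetchone()[0] or 0

    left_side = "many" if max_fanout(right, left) > 1 else "1"
    right_side = "many" if max_fanout(left, right) > 1 else "1"
    return f"{left_side}:{right_side}"


# Assumed toy data: account 10 has two users, each user has one account.
conn = sqlite3.connect(":memory:")
conn.execute("CREATE TABLE memberships (account_id INTEGER, user_id INTEGER)")
conn.executemany("INSERT INTO memberships VALUES (?, ?)", [(10, 1), (10, 2), (20, 3)])

relationship = cardinality(conn, "memberships", "account_id", "user_id")
print(relationship)  # 1:many
```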

**Primary Identifiers**
> "What's the main identifier for a [customer/user/account]? Are there multiple IDs for the same entity?"

Listen for:
- Primary keys vs business keys
- UUID vs integer IDs
- Legacy ID systems
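
When several IDs exist for one entity, counting NULLs and duplicates shows which of them can serve as a primary key. A minimal sketch, assuming a hypothetical `customers` table with a surrogate key, a business key, and a legacy ID, again on SQLite:

```python
import sqlite3


def key_profile(conn, table, column):
    """Hypothetical helper: a usable key has no NULLs and no duplicates."""
    sql = f"SELECT COUNT(*), COUNT({column}), COUNT(DISTINCT {column}) FROM {table}"
    total, non_null, distinct = conn.execute(sql).fetchone()
    return {
        "nulls": total - non_null,          # COUNT(col) skips NULLs
        "duplicates": non_null - distinct,  # extra rows sharing a value
        "usable_key": total == distinct,
    }


# Assumed toy data: email repeats and legacy_id is missing for one row.
conn = sqlite3.connect(":memory:")
conn.execute("CREATE TABLE customers (customer_id INTEGER, email TEXT, legacy_id INTEGER)")
conn.executemany(
    "INSERT INTO customers VALUES (?, ?, ?)",
    [(1, "a@example.com", 100), (2, "b@example.com", None), (3, "b@example.com", 102)],
)

profiles = {
    column: key_profile(conn, "customers", column)
    for column in ("customer_id", "email", "legacy_id")
}
print(profiles)
```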

**Key Metrics**
> "What are the 2-3 metrics people ask about most? How is each one calculated?"

Listen for:
- Exact formulas (ARR = monthly_revenue × 12)
- Which tables/columns feed each metric
- Time period conventions (trailing 7 days, calendar month, etc.)
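
A metric is fully pinned down only when the formula, source columns, and time window all appear in one query. The sketch below does this for ARR, assuming a hypothetical `invoices` table, a calendar-month window, and that only recurring charges count; confirm each of those choices with the analyst.

```python
import sqlite3


def arr_for_month(conn, month_start, next_month_start):
    """Hypothetical metric: recurring revenue in one calendar month, times 12."""
    sql = """
        SELECT COALESCE(SUM(amount), 0) * 12
        FROM invoices
        WHERE is_recurring = 1                -- assumption: one-off charges excluded
          AND billed_on >= ? AND billed_on < ?  -- half-open calendar-month window
    """
    return conn.execute(sql, (month_start, next_month_start)).fetchone()[0]


# Assumed toy data, for illustration only.
conn = sqlite3.connect(":memory:")
conn.execute("CREATE TABLE invoices (billed_on TEXT, amount INTEGER, is_recurring INTEGER)")
conn.executemany(
    "INSERT INTO invoices VALUES (?, ?, ?)",
    [
        ("2024-02-01", 100, 1),
        ("2024-02-15", 300, 1),
        ("2024-02-20", 999, 0),  # one-off charge
        ("2024-03-01", 100, 1),  # falls in the next month
    ],
)

arr = arr_for_month(conn, "2024-02-01", "2024-03-01")
print(arr)  # 4800, i.e. (100 + 300) * 12
```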

**Data Hygiene**
> "What should ALWAYS be filtered out of queries? (test data, fraud, internal users, etc.)"

Listen for:
- Standard WHERE clauses to always include
- Flag columns that indicate exclusions (is_test, is_internal, is_fraud)
- Specific values to exclude (status = 'deleted')
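
The flags and status value above combine into one standard WHERE clause, and it matters how that clause treats NULLs. A minimal sketch on SQLite with a hypothetical `users` table, assuming a NULL flag means "not flagged" (worth asking the analyst):

```python
import sqlite3

# Comparisons with NULL are never true, so this silently drops rows with NULLs.
NAIVE_FILTER = (
    "is_test = 0 AND is_internal = 0 AND is_fraud = 0 AND status <> 'deleted'"
)

# Assumption: NULL flags mean "not flagged" and a NULL status is not deleted.
STANDARD_FILTER = """
    COALESCE(is_test, 0) = 0
    AND COALESCE(is_internal, 0) = 0
    AND COALESCE(is_fraud, 0) = 0
    AND COALESCE(status, '') <> 'deleted'
"""


def user_ids(conn, where):
    """Hypothetical helper: IDs that survive the given filter."""
    sql = f"SELECT user_id FROM users WHERE {where} ORDER BY user_id"
    return [user_id for (user_id,) in conn.execute(sql)]


# Assumed toy data: one clean, one test, one deleted, one with NULLs.
conn = sqlite3.connect(":memory:")
conn.execute(
    "CREATE TABLE users (user_id INTEGER, is_test INTEGER, "
    "is_internal INTEGER, is_fraud INTEGER, status TEXT)"
)
conn.executemany(
    "INSERT INTO users VALUES (?, ?, ?, ?, ?)",
    [
        (1, 0, 0, 0, "active"),
        (2, 1, 0, 0, "active"),
        (3, 0, 0, 0, "deleted"),
        (4, None, 0, 0, None),
    ],
)

print(user_ids(conn, NAIVE_FILTER))     # [1]
print(user_ids(conn, STANDARD_FILTER))  # [1, 4]
```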

**Common Gotchas**
> "What mistakes do new analysts typically make with this data?"

Listen for:
- Confusing column names
- Timezone issues
- NULL handling quirks
- Historical vs current state tables
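
Two of these gotchas, timezones and NULL handling, change results without raising any error. The sketch below illustrates both on SQLite with a hypothetical `orders` table; the fixed UTC-8 offset is an assumption for brevity and ignores daylight saving time.

```python
import sqlite3

# Assumed toy data: timestamps are stored in UTC, one discount is missing.
conn = sqlite3.connect(":memory:")
conn.execute("CREATE TABLE orders (created_at_utc TEXT, discount REAL)")
conn.executemany(
    "INSERT INTO orders VALUES (?, ?)",
    [("2024-03-01 03:00:00", 10.0), ("2024-03-01 20:00:00", None)],
)

# Timezone: the same rows land on different calendar days after shifting.
utc_days = dict(conn.execute(
    "SELECT date(created_at_utc), COUNT(*) FROM orders GROUP BY 1"
))
local_days = dict(conn.execute(
    "SELECT date(created_at_utc, '-8 hours'), COUNT(*) FROM orders GROUP BY 1"
))

# NULLs: AVG skips them unless they are replaced with a value first.
avg_skipping_nulls, avg_nulls_as_zero = conn.execute(
    "SELECT AVG(discount), AVG(COALESCE(discount, 0)) FROM orders"
).fetchone()

print(utc_days, local_days)
print(avg_skipping_nulls, avg_nulls_as_zero)  # 10.0 5.0
```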

### Phase 3: Generate the Skill

Create a skill with this structure:

```
[company]-data-analyst/
├── SKILL.md
└── references/
    ├── entities.md          # Entity definitions and relationships
    ├── metrics.md           # KPI calculations
    ├── tables/              # One file per domain
    │   ├── [domain1].md
    │   └── [domain2].md
    └── dashboards.json      # Optional: existing dashboards catalog
```
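
One way to create this layout is sketched below. The helper name, the company `acme`, and the domain names are hypothetical; the optional `dashboards.json` is left out, and the files start empty so the templates can fill them.

```python
import tempfile
from pathlib import Path


def scaffold_skill(root, company, domains):
    """Hypothetical helper: create the skill folders and empty Markdown files."""
    skill_dir = Path(root) / f"{company}-data-analyst"
    references = skill_dir / "references"
    tables = references / "tables"
    tables.mkdir(parents=True, exist_ok=True)

    paths = [skill_dir / "SKILL.md", references / "entities.md", references / "metrics.md"]
    paths += [tables / f"{domain}.md" for domain in domains]
    for path in paths:
        path.touch()  # leaves the contents of an existing file untouched
    return skill_dir


with tempfile.TemporaryDirectory() as tmp:
    skill = scaffold_skill(tmp, "acme", ["billing", "product"])
    created = sorted(p.relative_to(skill).as_posix() for p in skill.rglob("*.md"))

print(created)
```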

**SKILL.md Template**: See `references/skill-template.md`

**SQL Dialect Section**: See `references/sql-dialects.md` and include the appropriate dialect notes.

**Reference File Template**: See `references/domain-template.md`

### Phase 4: Package and Deliver

1. Create all files in the skill directory
2. Package the directory as a zip file
3. Present it to the user with a summary of what was captured
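
The packaging step can be sketched with Python's `zipfile` module. The helper name and sample files are hypothetical, and keeping the skill folder as the archive's top-level entry is an assumption about how the zip will be unpacked.

```python
import tempfile
from pathlib import Path
from zipfile import ZIP_DEFLATED, ZipFile


def package_skill(skill_dir):
    """Hypothetical helper: write <skill_dir>.zip next to the skill folder."""
    skill_dir = Path(skill_dir)
    archive = skill_dir.parent / f"{skill_dir.name}.zip"
    with ZipFile(archive, "w", ZIP_DEFLATED) as zf:
        for path in sorted(skill_dir.rglob("*")):
            if path.is_file():
                # Assumption: entries are prefixed with the skill folder name.
                zf.write(path, path.relative_to(skill_dir.parent).as_posix())
    return archive


with tempfile.TemporaryDirectory() as tmp:
    skill = Path(tmp) / "acme-data-analyst"
    (skill / "references").mkdir(parents=True)
    (skill / "SKILL.md").write_text("# Skill\n", encoding="utf-8")
    (skill / "references" / "metrics.md").write_text("# Metrics\n", encoding="utf-8")

    with ZipFile(package_skill(skill)) as zf:
        packaged = sorted(zf.namelist())  # doubles as a file list for the summary

print(packaged)
```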

---

## Iteration Mode

Use when: The user has an existing skill but needs to add more context.

### Step 1: Load Existing Skill

Ask the user to upload their existing skill (zip or folder), or locate it if it is already in the session.

Read the current SKILL.md and reference files to understand what's already documented.
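
Since the skill may arrive as either a zip or a folder, it helps to read both into the same shape. A minimal sketch, assuming UTF-8 Markdown files; the helper name and sample content are hypothetical.

```python
import tempfile
from pathlib import Path
from zipfile import ZipFile


def load_skill(source):
    """Hypothetical helper: map each Markdown file's path to its text."""
    source = Path(source)
    if source.is_dir():
        return {
            path.relative_to(source).as_posix(): path.read_text(encoding="utf-8")
            for path in sorted(source.rglob("*.md"))
        }
    # Anything that is not a folder is assumed to be a zip archive.
    with ZipFile(source) as zf:
        return {
            name: zf.read(name).decode("utf-8")
            for name in zf.namelist()
            if name.endswith(".md")
        }


with tempfile.TemporaryDirectory() as tmp:
    folder = Path(tmp) / "skill"
    folder.mkdir()
    (folder / "SKILL.md").write_text("# Skill", encoding="utf-8")

    archive = Path(tmp) / "skill.zip"
    with ZipFile(archive, "w") as zf:
        zf.writestr("SKILL.md", "# Skill")

    from_folder = load_skill(folder)
    from_zip = load_skill(archive)

print(from_folder == from_zip)  # True
```

Zip entries keep whatever prefix they were archived with, so an archive built with a top-level folder yields keys that start with that folder's name.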

### Step 2: Identify the Gap

Ask: "What domain or topic needs more context? What queries are failing or producing wrong results?"

Common gaps:
- A new data domain (marketing, finance, product, etc.)
- Missing metric definitions
- Undocumented table relationships
- New terminology

### Step 3: Targeted Discovery

For the identified domain:

1. **Explore relevant tables**: Use `~~data warehouse` schema tools to find tables in that domain
2. **Ask domain-specific questions**:
   - "What tables are used for [domain] analysis?"
   - "What are the key metrics for [domain]?"
   - "Any special filters or gotchas for [domain] data?"

3. **Generate new reference file**: Create `references/[domain].md` using the domain template
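
For the table exploration step, a keyword match over table and column names gives a rough shortlist to confirm with the analyst. This is only a heuristic sketch; the schema, keywords, and helper name are hypothetical.

```python
def find_domain_tables(schema, keywords):
    """Hypothetical helper: tables whose name or columns mention any keyword."""
    keywords = [keyword.lower() for keyword in keywords]
    matches = []
    for table, columns in schema.items():
        names = [table.lower()] + [column.lower() for column in columns]
        if any(keyword in name for keyword in keywords for name in names):
            matches.append(table)
    return sorted(matches)


# Sample data: table name -> column names.
schema = {
    "campaigns": ["campaign_id", "channel"],
    "orders": ["order_id", "utm_source"],
    "invoices": ["invoice_id", "amount"],
}

candidates = find_domain_tables(schema, ["campaign", "utm"])
print(candidates)  # ['campaigns', 'orders']
```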

### Step 4: Update and Repackage

1. Add the new reference file
2. Update SKILL.md's "Knowledge Base Navigation" section to include the new domain
3. Repackage the skill
4. Present the updated skill to the user
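
The navigation update can be sketched as a small text edit. In the skill template, the section is a level-2 heading followed by a table with Domain, Reference File, and Use For columns; the helper name and domains are hypothetical.

```python
# The navigation section's heading in the skill template.
NAV_HEADING = "## Knowledge Base Navigation"


def add_nav_entry(skill_md, domain, path, use_for):
    """Hypothetical helper: append a row to the end of the navigation table."""
    entry = f"| {domain} | `{path}` | {use_for} |"
    lines = skill_md.splitlines()
    if entry in lines:
        return skill_md  # already listed, so re-running changes nothing

    start = lines.index(NAV_HEADING)
    # The section ends at the next level-2 heading or at the end of the file.
    end = next(
        (i for i in range(start + 1, len(lines)) if lines[i].startswith("## ")),
        len(lines),
    )
    # Step back to the last table row so the entry joins the existing table.
    while end > start + 1 and not lines[end - 1].startswith("|"):
        end -= 1
    lines.insert(end, entry)
    return "\n".join(lines) + "\n"


original = (
    "## Knowledge Base Navigation\n\n"
    "| Domain | Reference File | Use For |\n"
    "|--------|----------------|---------|\n"
    "| billing | `references/billing.md` | Invoices and payments |\n\n"
    "---\n\n"
    "## Notes\n"
)
updated = add_nav_entry(
    original, "marketing", "references/marketing.md", "Campaigns, attribution, leads"
)
print(updated)
```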

---

## Reference File Standards

Each reference file should include the fields that match the kind of content it documents:

### For Table Documentation
- **Location**: Full table path
- **Description**: What this table contains, when to use it
- **Primary Key**: How to uniquely identify rows
- **Update Frequency**: How often data refreshes
- **Key Columns**: Table with column name, type, description, notes
- **Relationships**: How this table joins to others
- **Sample Queries**: 2-3 common query patterns
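
The **Key Columns** field can be generated from the schema details plus the analyst's notes. A minimal sketch that renders it as a Markdown table; the helper name and column data are hypothetical.

```python
def key_columns_table(columns):
    """Hypothetical helper: render (name, type, description, notes) rows."""
    lines = ["| Column | Type | Description | Notes |", "|---|---|---|---|"]
    for row in columns:
        # Escape pipes so cell text cannot split a Markdown column.
        cells = [str(cell).replace("|", "\\|") for cell in row]
        lines.append("| " + " | ".join(cells) + " |")
    return "\n".join(lines)


# Assumed column metadata, for illustration only.
table_md = key_columns_table([
    ("user_id", "INTEGER", "Unique user identifier", "Primary key"),
    ("status", "TEXT", "Lifecycle state", "active | deleted"),
])
print(table_md)
```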

### For Metrics Documentation
- **Metric Name**: Human-readable name
- **Definition**: Plain English explanation
- **Formula**: Exact calculation with column references
- **Source Table(s)**: Where the data comes from
- **Caveats**: Edge cases, exclusions, gotchas

### For Entity Documentation
- **Entity Name**: What it's called
- **Definition**: What it represents in the business
- **Primary Table**: Where to find this entity
- **ID Field(s)**: How to identify it
- **Relationships**: How it relates to other entities
- **Common Filters**: Standard exclusions (internal, test, etc.)
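
The three field lists above can double as a completeness check. This sketch assumes each field appears as a bold label (such as `**Formula**`) in the reference text; the helper name and the draft entry are hypothetical.

```python
REQUIRED_FIELDS = {
    "table": ["Location", "Description", "Primary Key", "Update Frequency",
              "Key Columns", "Relationships", "Sample Queries"],
    "metric": ["Metric Name", "Definition", "Formula", "Source Table(s)", "Caveats"],
    "entity": ["Entity Name", "Definition", "Primary Table", "ID Field(s)",
               "Relationships", "Common Filters"],
}


def missing_fields(kind, text):
    """Hypothetical helper: required fields with no bold label in the text."""
    # Assumption: fields are written as **Field Name** labels.
    return [field for field in REQUIRED_FIELDS[kind] if f"**{field}**" not in text]


draft = """
- **Metric Name**: ARR
- **Definition**: Annualized recurring revenue
- **Formula**: monthly recurring revenue * 12
"""
print(missing_fields("metric", draft))  # ['Source Table(s)', 'Caveats']
```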

---

## Quality Checklist

Before delivering a generated skill, verify:

- [ ] SKILL.md has complete frontmatter (name, description)
- [ ] Entity disambiguation section is clear
- [ ] Key terminology is defined
- [ ] Standard filters/exclusions are documented
- [ ] At least 2-3 sample queries per domain
- [ ] SQL uses correct dialect syntax
- [ ] Reference files are linked from SKILL.md navigation section
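
The mechanical items (frontmatter, sample query count, links) can be roughly automated; clarity, terminology, filters, and dialect correctness still need a read-through. A minimal sketch, assuming the skill is loaded as a path-to-text dict, sample queries are fenced `sql` blocks, and a mention of the path anywhere in SKILL.md counts as a link. The helper name and sample files are hypothetical.

```python
import re

SQL_FENCE = "`" * 3 + "sql"


def check_skill(files):
    """Hypothetical helper: list problems found in a {path: text} mapping."""
    problems = []
    skill = files.get("SKILL.md", "")

    # Frontmatter is the text between the first two "---" lines.
    match = re.match(r"---\n(.*?)\n---", skill, re.DOTALL)
    frontmatter = match.group(1) if match else ""
    for key in ("name", "description"):
        if not re.search(rf"^{key}:", frontmatter, re.MULTILINE):
            problems.append(f"frontmatter missing {key}")

    for path, text in sorted(files.items()):
        # Assumption: any mention of the path in SKILL.md counts as a link.
        if path.startswith("references/") and path not in skill:
            problems.append(f"not linked: {path}")
        # Assumption: domain files live under references/tables/.
        if path.startswith("references/tables/") and text.count(SQL_FENCE) < 2:
            problems.append(f"fewer than 2 sample queries: {path}")
    return problems


files = {
    "SKILL.md": "---\nname: acme-data-analyst\n---\n"
                "- [billing](references/tables/billing.md)\n",
    "references/metrics.md": "# Metrics\n",
    "references/tables/billing.md": f"{SQL_FENCE}\n...\n{SQL_FENCE}\n...\n",
}
problems = check_skill(files)
print(problems)
```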
