# Domain Reference File Template

Use this template to create a reference file for a specific data domain (e.g., revenue, users, marketing). Replace every bracketed placeholder with real values from that domain.

---

```markdown
# [DOMAIN_NAME] Tables

This document contains [domain]-related tables, metrics, and query patterns.

---

## Quick Reference

### Business Context

[2-3 sentences explaining what this domain covers and key concepts]

### Entity Clarification

**"[AMBIGUOUS_TERM]" can mean:**
- **[MEANING_1]**: [DEFINITION] ([TABLE]: [ID_FIELD])
- **[MEANING_2]**: [DEFINITION] ([TABLE]: [ID_FIELD])

Always clarify which one before querying.

### Standard Filters

For [domain] queries, always:
```sql
WHERE [STANDARD_FILTER_1]
  AND [STANDARD_FILTER_2]
```

---

## Key Tables

### [TABLE_1_NAME]
**Location**: `[project.dataset.table]` or `[schema.table]`
**Description**: [What this table contains, when to use it]
**Primary Key**: [COLUMN(S)]
**Update Frequency**: [Daily/Hourly/Real-time] ([LAG] lag)
**Partitioned By**: [PARTITION_COLUMN] (if applicable)

| Column | Type | Description | Notes |
|--------|------|-------------|-------|
| **[column_1]** | [TYPE] | [DESCRIPTION] | [GOTCHA_OR_CONTEXT] |
| **[column_2]** | [TYPE] | [DESCRIPTION] | |
| **[column_3]** | [TYPE] | [DESCRIPTION] | Nullable |

**Relationships**:
- Joins to `[OTHER_TABLE]` on `[JOIN_KEY]`
- Parent of `[CHILD_TABLE]` via `[FOREIGN_KEY]`

**Nested/Struct Fields** (if applicable):
- `[struct_name].[field_1]`: [DESCRIPTION]
- `[struct_name].[field_2]`: [DESCRIPTION]

---

### [TABLE_2_NAME]
[REPEAT FORMAT]

---

## Key Metrics

| Metric | Definition | Table | Formula | Notes |
|--------|------------|-------|---------|-------|
| [METRIC_1] | [DEFINITION] | [TABLE] | `[FORMULA]` | [CAVEATS] |
| [METRIC_2] | [DEFINITION] | [TABLE] | `[FORMULA]` | |

---

## Sample Queries

### [QUERY_PURPOSE_1]
```sql
-- [Brief description of what this query does]
SELECT
    [columns]
FROM [table]
WHERE [standard_filters]
GROUP BY [grouping]
ORDER BY [ordering]
```

### [QUERY_PURPOSE_2]
```sql
[ANOTHER_COMMON_QUERY]
```

### [QUERY_PURPOSE_3]: [More Complex Pattern]
```sql
WITH [cte_name] AS (
    [CTE_LOGIC]
)
SELECT
    [final_columns]
FROM [cte_name]
[joins_and_filters]
```

---

## Common Gotchas

1. **[GOTCHA_1]**: [EXPLANATION]
   - Wrong: `[INCORRECT_APPROACH]`
   - Right: `[CORRECT_APPROACH]`

2. **[GOTCHA_2]**: [EXPLANATION]

---

## Related Dashboards (if applicable)

| Dashboard | Link | Use For |
|-----------|------|---------|
| [DASHBOARD_1] | [URL] | [DESCRIPTION] |
| [DASHBOARD_2] | [URL] | [DESCRIPTION] |
```
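
As a rough illustration of how the Standard Filters and Common Gotchas sections might be filled in, here is a minimal sketch of one wrong/right pair: a parent-to-child join that double-counts revenue. The `invoices` and `line_items` tables, their columns, the rows, and the filters are all hypothetical, and SQLite stands in for whatever warehouse you actually use.

```python
import sqlite3

# Hypothetical revenue schema and rows, invented for illustration only.
conn = sqlite3.connect(":memory:")
conn.executescript("""
CREATE TABLE invoices (
    invoice_id INTEGER PRIMARY KEY, amount INTEGER, status TEXT, is_test INTEGER
);
CREATE TABLE line_items (invoice_id INTEGER, sku TEXT);
INSERT INTO invoices VALUES
    (1, 100, 'paid', 0), (2, 50, 'paid', 0),
    (3, 70, 'void', 0), (4, 999, 'paid', 1);
INSERT INTO line_items VALUES
    (1, 'seat'), (1, 'seat'), (2, 'seat'), (3, 'seat'), (4, 'seat');
""")

# Assumed standard filters: keep paid invoices, drop test data.
STANDARD_FILTERS = "i.status = 'paid' AND i.is_test = 0"

# Wrong: the join repeats invoice 1 once per matching line item.
WRONG = f"""
SELECT SUM(i.amount)
FROM invoices i
JOIN line_items l ON l.invoice_id = i.invoice_id
WHERE l.sku = 'seat' AND {STANDARD_FILTERS}
"""

# Right: EXISTS filters on the child table without multiplying parent rows.
RIGHT = f"""
SELECT SUM(i.amount)
FROM invoices i
WHERE {STANDARD_FILTERS}
  AND EXISTS (SELECT 1 FROM line_items l
              WHERE l.invoice_id = i.invoice_id AND l.sku = 'seat')
"""

wrong_total = conn.execute(WRONG).fetchone()[0]
right_total = conn.execute(RIGHT).fetchone()[0]
print(wrong_total, right_total)  # 250 150
```

Both queries run without error, which is why a gotcha like this is worth documenting with the wrong and right versions side by side.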

---

## Tips for Creating Domain Files

1. **Start with the most-queried tables** - Don't try to document everything
2. **Include column-level detail only for important columns** - Skip obvious ones like `created_at`
3. **Prefer real query examples over abstract descriptions** - Show, don't tell
4. **Document gotchas prominently** - They save readers the most time
5. **Keep sample queries runnable** - Use real table and column names
6. **Note nested/struct fields explicitly** - They often trip people up
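
One way to keep sample queries runnable is to check them automatically. This is a minimal sketch, assuming one statement per `sql` block and a SQLite copy of the schema; the `check_queries` helper and the `users` table are hypothetical. It flags leftover placeholders and asks the database to compile each query with `EXPLAIN` rather than run it.

```python
import re
import sqlite3

FENCE = "`" * 3
SQL_BLOCK = re.compile(rf"^{FENCE}sql\n(.*?)^{FENCE}$", re.MULTILINE | re.DOTALL)
PLACEHOLDER = re.compile(r"\[[A-Za-z_][A-Za-z0-9_ ]*\]")


def check_queries(markdown, conn):
    """Hypothetical helper: return (block_number, problem) for each bad SQL block."""
    problems = []
    for number, match in enumerate(SQL_BLOCK.finditer(markdown), start=1):
        sql = match.group(1).strip()
        leftovers = PLACEHOLDER.findall(sql)
        if leftovers:
            problems.append((number, "unfilled: " + ", ".join(leftovers)))
            continue
        if sql.upper().startswith("WHERE"):
            continue  # Standard Filters blocks are fragments, not full queries.
        try:
            # Assumes one statement per block; EXPLAIN compiles it without running it.
            conn.execute("EXPLAIN\n" + sql)
        except sqlite3.Error as exc:
            problems.append((number, str(exc)))
    return problems


# Hypothetical schema and domain file: one valid query, one bad column, one placeholder.
conn = sqlite3.connect(":memory:")
conn.execute("CREATE TABLE users (user_id INTEGER, plan_name TEXT)")
queries = [
    "SELECT plan_name, COUNT(*) FROM users GROUP BY plan_name",
    "SELECT missing_col FROM users",
    "SELECT [columns] FROM users",
]
doc = "\n".join(f"{FENCE}sql\n{q}\n{FENCE}" for q in queries)

problems = check_queries(doc, conn)
print([number for number, _ in problems])  # [2, 3]
```

Dialects that quote identifiers with square brackets, such as SQL Server, would need a stricter placeholder pattern to avoid false positives.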

## Suggested Domain Files

Common domains to document (create a separate file for each):

- `revenue.md` - Billing, subscriptions, ARR, transactions
- `users.md` - Accounts, authentication, user attributes
- `product.md` - Feature usage, events, sessions
- `growth.md` - DAU/WAU/MAU, retention, activation
- `sales.md` - CRM, pipeline, opportunities
- `marketing.md` - Campaigns, attribution, leads
- `support.md` - Tickets, CSAT, response times
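
Starter files for these domains could be generated from the template. A minimal sketch, assuming only the `[DOMAIN_NAME]` and `[domain]` placeholders are filled automatically; the `scaffold` helper is hypothetical, `TEMPLATE` is a shortened stand-in for the full template, and a temporary directory stands in for the real output folder.

```python
import tempfile
from pathlib import Path

DOMAINS = ["revenue", "users", "product", "growth", "sales", "marketing", "support"]

# Shortened stand-in for the full template (assumption for brevity).
TEMPLATE = (
    "# [DOMAIN_NAME] Tables\n\n"
    "This document contains [domain]-related tables, metrics, and query patterns.\n"
)


def scaffold(template, out_dir, domains):
    """Hypothetical helper: write one starter file per domain, skipping existing files."""
    out_dir.mkdir(parents=True, exist_ok=True)
    created = []
    for domain in domains:
        path = out_dir / f"{domain}.md"
        if path.exists():
            continue  # Never overwrite a file that may have been filled in.
        text = template.replace("[DOMAIN_NAME]", domain.capitalize())
        text = text.replace("[domain]", domain)
        path.write_text(text, encoding="utf-8")
        created.append(path.name)
    return created


out_dir = Path(tempfile.mkdtemp())
created = scaffold(TEMPLATE, out_dir, DOMAINS)
print(len(created))  # 7
```

Skipping existing files makes the script safe to rerun after adding a new domain to the list.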
