# Example: Generated Skill

This page shows what a generated skill looks like after the bootstrap process, using a fictional e-commerce company called "ShopCo" that runs on Snowflake.

---

## Example SKILL.md

```markdown
---
name: shopco-data-analyst
description: "ShopCo data analysis skill for Snowflake. Provides context for querying e-commerce data including customer, order, and product analytics. Use when analyzing ShopCo data for: (1) Revenue and order metrics, (2) Customer behavior and retention, (3) Product performance, or any data questions requiring ShopCo-specific context."
---

# ShopCo Data Analysis

## SQL Dialect: Snowflake

- **Table references**: `SHOPCO_DW.SCHEMA.TABLE` or with quotes for case-sensitive: `"Column_Name"`
- **Safe division**: `DIV0(a, b)` returns 0, `DIV0NULL(a, b)` returns NULL
- **Date functions**:
  - `DATE_TRUNC('MONTH', date_col)`
  - `DATEADD(DAY, -1, date_col)`
  - `DATEDIFF(DAY, start_date, end_date)`
- **Column exclusion**: `SELECT * EXCLUDE (column_to_exclude)`

---

## Entity Disambiguation

**"Customer" can mean:**
- **User**: A login account that can browse and save items (CORE.DIM_USERS: user_id)
- **Customer**: A user who has made at least one purchase (CORE.DIM_CUSTOMERS: customer_id)
- **Account**: A billing entity, can have multiple users in B2B (CORE.DIM_ACCOUNTS: account_id)

**Relationships:**
- User → Customer: 1:1 (customer_id = user_id for purchasers)
- Account → User: 1:many (join on account_id)

---

## Business Terminology

| Term | Definition | Notes |
|------|------------|-------|
| GMV | Gross Merchandise Value - total order value before returns/discounts | Use for top-line reporting |
| NMV | Net Merchandise Value - GMV minus returns and discounts | Use for actual revenue |
| AOV | Average Order Value - NMV / order count | Exclude $0 orders |
| LTV | Lifetime Value - total NMV per customer since first order | Rolling calc, updates daily |
| CAC | Customer Acquisition Cost - marketing spend / new customers | By cohort month |

---

## Standard Filters

Always apply these filters unless explicitly told otherwise:

```sql
-- Exclude test and internal orders
WHERE order_status != 'TEST'
  AND customer_type != 'INTERNAL'
  AND is_employee_order = FALSE

-- Exclude cancelled orders for revenue metrics
  AND order_status NOT IN ('CANCELLED', 'FRAUDULENT')
```

---

## Key Metrics

### Gross Merchandise Value (GMV)
- **Definition**: Total value of all orders placed
- **Formula**: `SUM(order_total_gross)`
- **Source**: `CORE.FCT_ORDERS.order_total_gross`
- **Time grain**: Daily, aggregated to weekly/monthly
- **Caveats**: Includes orders that may later be cancelled or returned

### Net Revenue
- **Definition**: Actual revenue after returns and discounts
- **Formula**: `SUM(order_total_gross - return_amount - discount_amount)`
- **Source**: `CORE.FCT_ORDERS`
- **Caveats**: Returns can occur up to 90 days post-order; use settled_revenue for finalized numbers

---

## Knowledge Base Navigation

| Domain | Reference File | Use For |
|--------|----------------|---------|
| Orders | `references/orders.md` | Order tables, GMV/NMV calculations |
| Customers | `references/customers.md` | User/customer entities, LTV, cohorts |
| Products | `references/products.md` | Catalog, inventory, categories |

---

## Common Query Patterns

### Daily GMV by Channel
```sql
SELECT
    DATE_TRUNC('DAY', order_timestamp) AS order_date,
    channel,
    SUM(order_total_gross) AS gmv,
    COUNT(DISTINCT order_id) AS order_count
FROM SHOPCO_DW.CORE.FCT_ORDERS
WHERE order_status NOT IN ('TEST', 'CANCELLED', 'FRAUDULENT')
  AND order_timestamp >= DATEADD(DAY, -30, CURRENT_DATE())
GROUP BY 1, 2
ORDER BY 1 DESC, 3 DESC
```

### Customer Cohort Retention
```sql
WITH cohorts AS (
    SELECT
        customer_id,
        DATE_TRUNC('MONTH', first_order_date) AS cohort_month
    FROM SHOPCO_DW.CORE.DIM_CUSTOMERS
)
SELECT
    c.cohort_month,
    DATEDIFF(MONTH, c.cohort_month, DATE_TRUNC('MONTH', o.order_timestamp)) AS months_since_first,
    COUNT(DISTINCT c.customer_id) AS active_customers
FROM cohorts c
JOIN SHOPCO_DW.CORE.FCT_ORDERS o ON c.customer_id = o.customer_id
WHERE o.order_status NOT IN ('TEST', 'CANCELLED')
GROUP BY 1, 2
ORDER BY 1, 2
```
```
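
One way to sanity-check a generated skill is to run its definitions on a handful of rows. The minimal sketch below combines the standard filters with the GMV, NMV, and AOV definitions, using SQLite in place of Snowflake so it runs locally. The rows and the `RETAIL` customer type are hypothetical. It also assumes that `customer_type` and `is_employee_order` live on the orders table, that a "$0 order" means a gross total of 0, and that a NULL `return_amount` means nothing has been returned yet.

```python
import sqlite3

# SQLite stands in for Snowflake; every row below is hypothetical.
# Assumption: customer_type and is_employee_order are columns on the orders table.
conn = sqlite3.connect(":memory:")
conn.execute("""
    CREATE TABLE fct_orders (
        order_id TEXT, order_status TEXT, customer_type TEXT,
        is_employee_order INTEGER, order_total_gross REAL,
        discount_amount REAL, return_amount REAL
    )
""")
conn.executemany(
    "INSERT INTO fct_orders VALUES (?, ?, ?, ?, ?, ?, ?)",
    [
        ("o1", "DELIVERED", "RETAIL", 0, 100.0, 10.0, 0.0),
        ("o2", "RETURNED", "RETAIL", 0, 50.0, 0.0, 20.0),
        ("o3", "SHIPPED", "RETAIL", 0, 30.0, 0.0, None),     # return not yet recorded
        ("o4", "DELIVERED", "RETAIL", 0, 0.0, 0.0, 0.0),     # $0 order
        ("o5", "TEST", "RETAIL", 0, 999.0, 0.0, 0.0),        # filtered out
        ("o6", "CANCELLED", "RETAIL", 0, 70.0, 0.0, 0.0),    # filtered out
        ("o7", "DELIVERED", "INTERNAL", 0, 80.0, 0.0, 0.0),  # filtered out
        ("o8", "DELIVERED", "RETAIL", 1, 60.0, 0.0, 0.0),    # filtered out
    ],
)

gmv, nmv, aov = conn.execute("""
    WITH valid AS (
        SELECT
            order_total_gross AS gross,
            -- Assumption: a NULL amount is treated as 0
            order_total_gross
                - COALESCE(return_amount, 0)
                - COALESCE(discount_amount, 0) AS net
        FROM fct_orders
        WHERE order_status NOT IN ('TEST', 'CANCELLED', 'FRAUDULENT')
          AND customer_type != 'INTERNAL'
          AND is_employee_order = 0
    )
    SELECT
        SUM(gross),
        SUM(net),
        -- Assumption: $0 orders (gross = 0) are left out of the AOV denominator
        SUM(net) / NULLIF(SUM(CASE WHEN gross > 0 THEN 1 ELSE 0 END), 0)
    FROM valid
""").fetchone()

print(gmv, nmv, aov)  # 180.0 150.0 50.0
```

The `COALESCE` calls matter because subtracting a NULL yields NULL, and `SUM` skips NULLs, so an order with a missing `return_amount` would silently drop out of NMV.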

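The cohort query returns counts of active customers rather than rates. The sketch below reproduces its logic in SQLite (year and month arithmetic replaces `DATEDIFF(MONTH, ...)`) and then divides each count by the month-0 count. The rows are hypothetical, and treating month 0 as the cohort size is an assumption that holds only when every customer's first order survives the status filter.

```python
import sqlite3

# SQLite stands in for Snowflake; every row below is hypothetical.
conn = sqlite3.connect(":memory:")
conn.execute("CREATE TABLE dim_customers (customer_id TEXT, first_order_date TEXT)")
conn.execute(
    "CREATE TABLE fct_orders (customer_id TEXT, order_timestamp TEXT, order_status TEXT)"
)
conn.executemany(
    "INSERT INTO dim_customers VALUES (?, ?)",
    [("c1", "2023-12-05"), ("c2", "2023-12-20")],
)
conn.executemany(
    "INSERT INTO fct_orders VALUES (?, ?, ?)",
    [
        ("c1", "2023-12-05 10:00:00", "DELIVERED"),
        ("c2", "2023-12-20 09:30:00", "DELIVERED"),
        ("c1", "2024-01-02 12:00:00", "DELIVERED"),
        ("c1", "2024-01-25 18:00:00", "SHIPPED"),    # same customer and month: counted once
        ("c2", "2024-01-15 08:00:00", "CANCELLED"),  # filtered out
    ],
)

rows = conn.execute("""
    SELECT
        strftime('%Y-%m', c.first_order_date) AS cohort_month,
        -- Calendar months between the first order and this order
        (CAST(strftime('%Y', o.order_timestamp) AS INTEGER)
            - CAST(strftime('%Y', c.first_order_date) AS INTEGER)) * 12
        + CAST(strftime('%m', o.order_timestamp) AS INTEGER)
        - CAST(strftime('%m', c.first_order_date) AS INTEGER) AS months_since_first,
        COUNT(DISTINCT c.customer_id) AS active_customers
    FROM dim_customers c
    JOIN fct_orders o ON c.customer_id = o.customer_id
    WHERE o.order_status NOT IN ('TEST', 'CANCELLED')
    GROUP BY 1, 2
    ORDER BY 1, 2
""").fetchall()

# Assumption: the month-0 active count equals the cohort size.
cohort_size = {cohort: active for cohort, month, active in rows if month == 0}
retention = {
    (cohort, month): active / cohort_size[cohort] for cohort, month, active in rows
}

print(retention)  # {('2023-12', 0): 1.0, ('2023-12', 1): 0.5}
```
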
---

## Example references/orders.md

```markdown
# Orders Tables

Order and transaction data for ShopCo.

---

## Key Tables

### FCT_ORDERS
**Location**: `SHOPCO_DW.CORE.FCT_ORDERS`
**Description**: Fact table of all orders. One row per order.
**Primary Key**: `order_id`
**Update Frequency**: Hourly (15 min lag)
**Partitioned By**: `order_date`

| Column | Type | Description | Notes |
|--------|------|-------------|-------|
| **order_id** | VARCHAR | Unique order identifier | |
| **customer_id** | VARCHAR | FK to DIM_CUSTOMERS | NULL for guest checkout |
| **order_timestamp** | TIMESTAMP_NTZ | When order was placed | UTC |
| **order_date** | DATE | Date portion of order_timestamp | Partition column |
| **order_status** | VARCHAR | Current status | PENDING, SHIPPED, DELIVERED, CANCELLED, RETURNED |
| **channel** | VARCHAR | Acquisition channel | WEB, APP, MARKETPLACE |
| **order_total_gross** | DECIMAL(12,2) | Pre-discount total | |
| **discount_amount** | DECIMAL(12,2) | Total discounts applied | |
| **return_amount** | DECIMAL(12,2) | Value of returned items | Updates async |

**Relationships**:
- Joins to `DIM_CUSTOMERS` on `customer_id`
- Parent of `FCT_ORDER_ITEMS` via `order_id`

---

## Sample Queries

### Orders with Returns Rate
```sql
SELECT
    DATE_TRUNC('WEEK', order_date) AS week,
    COUNT(*) AS total_orders,
    SUM(CASE WHEN return_amount > 0 THEN 1 ELSE 0 END) AS orders_with_returns,
    DIV0(SUM(CASE WHEN return_amount > 0 THEN 1 ELSE 0 END), COUNT(*)) AS return_rate
FROM SHOPCO_DW.CORE.FCT_ORDERS
WHERE order_status NOT IN ('TEST', 'CANCELLED')
  AND order_date >= DATEADD(MONTH, -3, CURRENT_DATE())
GROUP BY 1
ORDER BY 1
```
```
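
The return-rate query can be traced by hand with a plain-Python sketch of the same steps: filter by status, bucket by week, and divide safely. The orders and the `div0` and `week_start` helpers are hypothetical, Monday-start weeks are an assumption (Snowflake's week boundary depends on the `WEEK_START` parameter), and the three-month date window is left out for brevity.

```python
from collections import defaultdict
from datetime import date, timedelta


def div0(a, b):
    """Hypothetical stand-in for DIV0: return 0 when the divisor is 0."""
    return 0 if b == 0 else a / b


def week_start(day):
    """Hypothetical stand-in for DATE_TRUNC('WEEK', ...), assuming Monday-start weeks."""
    return day - timedelta(days=day.weekday())


# Hypothetical (order_date, order_status, return_amount) rows; None represents NULL.
orders = [
    (date(2024, 1, 2), "DELIVERED", 0.0),
    (date(2024, 1, 4), "RETURNED", 20.0),
    (date(2024, 1, 5), "CANCELLED", 0.0),  # filtered out
    (date(2024, 1, 9), "SHIPPED", None),
]

totals = defaultdict(int)
returns = defaultdict(int)
for order_date, status, return_amount in orders:
    if status in ("TEST", "CANCELLED"):
        continue
    week = week_start(order_date)
    totals[week] += 1
    # As in the SQL CASE expression, a NULL amount does not count as a return.
    if return_amount is not None and return_amount > 0:
        returns[week] += 1

return_rate = {week: div0(returns[week], total) for week, total in sorted(totals.items())}

for week, rate in return_rate.items():
    print(week, rate)
```

Because `return_amount` is filled in asynchronously, the most recent weeks will tend to understate the final return rate.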

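The note that `customer_id` is NULL for guest checkout affects any join to `DIM_CUSTOMERS`: NULL matches nothing, so an inner join drops guest orders while a left join keeps them. A minimal sketch of the difference, assuming hypothetical rows and SQLite in place of Snowflake:

```python
import sqlite3

# SQLite stands in for Snowflake; every row below is hypothetical.
conn = sqlite3.connect(":memory:")
conn.execute("CREATE TABLE dim_customers (customer_id TEXT)")
conn.execute(
    "CREATE TABLE fct_orders (order_id TEXT, customer_id TEXT, order_total_gross REAL)"
)
conn.executemany("INSERT INTO dim_customers VALUES (?)", [("c1",), ("c2",)])
conn.executemany(
    "INSERT INTO fct_orders VALUES (?, ?, ?)",
    [("o1", "c1", 100.0), ("o2", "c2", 50.0), ("o3", None, 30.0)],  # o3 is a guest order
)

# The inner join keeps only orders whose customer_id matches a customer row.
inner = conn.execute("""
    SELECT COUNT(*), SUM(o.order_total_gross)
    FROM fct_orders o
    JOIN dim_customers c ON o.customer_id = c.customer_id
""").fetchone()

# The left join keeps every order, including the guest checkout.
left = conn.execute("""
    SELECT COUNT(*), SUM(o.order_total_gross)
    FROM fct_orders o
    LEFT JOIN dim_customers c ON o.customer_id = c.customer_id
""").fetchone()

print(inner)  # (2, 150.0)
print(left)   # (3, 180.0)
```
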
---

This example demonstrates:
- Complete frontmatter with a description that states when to trigger the skill
- Dialect-specific SQL notes
- Clear entity disambiguation
- Terminology glossary
- Standard filters as copy-paste SQL
- Metric definitions with formulas
- Navigation to reference files
- Complete query examples written in the target dialect
