# Generated Skill Template

Use this template when generating a new data analysis skill. Replace every `[PLACEHOLDER]` value, and follow then delete bracketed instructions such as `[REPEAT FORMAT]`.
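
Placeholders that have one value across the whole skill, such as `[COMPANY]` and `[WAREHOUSE_TYPE]`, can be filled mechanically. A minimal sketch, assuming a hypothetical `fill_template` helper and made-up values (`Acme`, `Snowflake`):

```python
import re

# Matches single-token placeholders such as [COMPANY] or [domain1].
PLACEHOLDER = re.compile(r"\[([A-Za-z0-9_]+)\]")


def fill_template(template: str, values: dict) -> str:
    """Hypothetical helper: substitute known placeholders, leave the rest as-is."""
    # Lookup is case-sensitive, so [company] and [COMPANY] can differ.
    return PLACEHOLDER.sub(lambda m: values.get(m.group(1), m.group(0)), template)


# Assumed example values, for illustration only.
values = {"COMPANY": "Acme", "company": "acme", "WAREHOUSE_TYPE": "Snowflake"}

print(fill_template("name: [company]-data-analyst", values))
# name: acme-data-analyst
print(fill_template("[COMPANY] on [WAREHOUSE_TYPE]: [TABLE]", values))
# Acme on Snowflake: [TABLE]
```

Tokens that recur with a different value each time (`[DEFINITION]`, `[SAMPLE_QUERY]`) are best left out of `values` and filled by hand.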

---

```markdown
---
name: [company]-data-analyst
description: "[COMPANY] data analysis skill. Provides context for querying [WAREHOUSE_TYPE] including entity definitions, metric calculations, and common query patterns. Use when analyzing [COMPANY] data for: (1) [PRIMARY_USE_CASE_1], (2) [PRIMARY_USE_CASE_2], (3) [PRIMARY_USE_CASE_3], or any data questions requiring [COMPANY]-specific context."
---

# [COMPANY] Data Analysis

## SQL Dialect: [WAREHOUSE_TYPE]

[INSERT APPROPRIATE DIALECT SECTION FROM sql-dialects.md]

---

## Entity Disambiguation

When users mention these terms, clarify which entity they mean:

[EXAMPLE FORMAT - customize based on discovery:]

**"User" can mean:**
- **Account**: An individual login/profile ([PRIMARY_TABLE]: [ID_FIELD])
- **Organization**: A billing entity that can have multiple accounts ([ORG_TABLE]: [ORG_ID])
- **[OTHER_TYPE]**: [DEFINITION] ([TABLE]: [ID])

**Relationships:**
- [ENTITY_1] → [ENTITY_2]: [RELATIONSHIP_TYPE] (join on [JOIN_KEY])

---

## Business Terminology

| Term | Definition | Notes |
|------|------------|-------|
| [TERM_1] | [DEFINITION] | [CONTEXT/GOTCHA] |
| [TERM_2] | [DEFINITION] | [CONTEXT/GOTCHA] |
| [ACRONYM] | [FULL_NAME] - [EXPLANATION] | |

---

## Standard Filters

Always apply these filters unless explicitly told otherwise:

```sql
-- Exclude test/internal data
WHERE [TEST_FLAG_COLUMN] = FALSE
  AND [INTERNAL_FLAG_COLUMN] = FALSE

-- Exclude invalid/fraud
  AND [STATUS_COLUMN] != '[EXCLUDED_STATUS]'

-- [OTHER STANDARD EXCLUSIONS]
```

**When to override:**
- [SCENARIO_1]: Include [NORMALLY_EXCLUDED] when [CONDITION]

---

## Key Metrics

### [METRIC_1_NAME]
- **Definition**: [PLAIN_ENGLISH_EXPLANATION]
- **Formula**: `[EXACT_CALCULATION]`
- **Source**: `[TABLE_NAME].[COLUMN_NAME]`
- **Time grain**: [DAILY/WEEKLY/MONTHLY]
- **Caveats**: [EDGE_CASES_OR_GOTCHAS]

### [METRIC_2_NAME]
[REPEAT FORMAT]

---

## Data Freshness

| Table | Update Frequency | Typical Lag |
|-------|------------------|-------------|
| [TABLE_1] | [FREQUENCY] | [LAG] |
| [TABLE_2] | [FREQUENCY] | [LAG] |

To check data freshness:
```sql
SELECT MAX([DATE_COLUMN]) as latest_data FROM [TABLE]
```

---

## Knowledge Base Navigation

Use these reference files for detailed table documentation:

| Domain | Reference File | Use For |
|--------|----------------|---------|
| [DOMAIN_1] | `references/[domain1].md` | [BRIEF_DESCRIPTION] |
| [DOMAIN_2] | `references/[domain2].md` | [BRIEF_DESCRIPTION] |
| Entities | `references/entities.md` | Entity definitions and relationships |
| Metrics | `references/metrics.md` | KPI calculations and formulas |

---

## Common Query Patterns

### [PATTERN_1_NAME]
```sql
[SAMPLE_QUERY]
```

### [PATTERN_2_NAME]
```sql
[SAMPLE_QUERY]
```

---

## Troubleshooting

### Common Mistakes
- **[MISTAKE_1]**: [EXPLANATION] → [CORRECT_APPROACH]
- **[MISTAKE_2]**: [EXPLANATION] → [CORRECT_APPROACH]

### Access Issues
- If you encounter permission errors on `[TABLE]`: [WORKAROUND]
- For PII-restricted columns: [ALTERNATIVE_APPROACH]

### Performance Tips
- Filter by `[PARTITION_COLUMN]` first to reduce data scanned
- For large tables, use `LIMIT` during exploration
- Prefer `[AGGREGATED_TABLE]` over `[RAW_TABLE]` when possible
```
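
It can help to try the filled-in Standard Filters and Data Freshness queries on a few rows before committing them, since a plain `!=` status check silently drops rows whose status is `NULL`. A minimal sketch, assuming a hypothetical `orders` table with made-up columns and rows, and using SQLite (flags stored as `0`/`1`) as a stand-in for the real warehouse:

```python
import sqlite3

conn = sqlite3.connect(":memory:")
# Hypothetical table, columns, and rows, for illustration only.
conn.execute(
    "CREATE TABLE orders ("
    "id INTEGER, is_test INTEGER, is_internal INTEGER, "
    "status TEXT, created_at TEXT)"
)
conn.executemany(
    "INSERT INTO orders VALUES (?, ?, ?, ?, ?)",
    [
        (1, 0, 0, "paid", "2024-01-01"),
        (2, 1, 0, "paid", "2024-01-02"),   # test row
        (3, 0, 1, "paid", "2024-01-03"),   # internal row
        (4, 0, 0, "fraud", "2024-01-04"),  # excluded status
        (5, 0, 0, None, "2024-01-05"),     # status not set
    ],
)


def filtered_ids(status_clause: str) -> list:
    """Hypothetical helper: apply the test/internal filters plus a status clause."""
    query = (
        "SELECT id FROM orders WHERE is_test = 0 AND is_internal = 0 "
        f"AND {status_clause} ORDER BY id"
    )
    return [row[0] for row in conn.execute(query)]


# NULL != 'fraud' evaluates to unknown, so row 5 is filtered out.
strict = filtered_ids("status != 'fraud'")
# An explicit IS NULL branch keeps row 5.
null_safe = filtered_ids("(status != 'fraud' OR status IS NULL)")
# ISO-formatted date strings sort chronologically, so MAX gives the latest.
latest = conn.execute(
    "SELECT MAX(created_at) AS latest_data FROM orders"
).fetchone()[0]

print(strict)     # [1]
print(null_safe)  # [1, 5]
print(latest)     # 2024-01-05
```

Whether unset statuses should be kept depends on the company's data, so the choice is worth recording in the generated skill.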

---

## Customization Notes

When generating a skill:

1. **Fill all placeholders** - Don't leave any `[PLACEHOLDER]` text
2. **Remove unused sections** - If they don't have dashboards, remove that section
3. **Add specificity** - Generic advice is less useful than specific column names and values
4. **Include real examples** - Sample queries should use actual table/column names
5. **Keep it scannable** - Use tables and code blocks liberally
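
The first rule lends itself to an automated check. A minimal sketch, assuming a hypothetical `find_leftovers` helper and a made-up draft; it treats any bracketed text that starts with a letter and is not an inline Markdown link as unfilled:

```python
import re

# Bracketed text starting with a letter, not followed by "(" (inline link).
LEFTOVER = re.compile(r"\[[A-Za-z][^\[\]\n]*\](?!\()")


def find_leftovers(text: str) -> list:
    """Hypothetical helper: return (line_number, token) for each suspect token."""
    return [
        (number, match.group(0))
        for number, line in enumerate(text.splitlines(), start=1)
        for match in LEFTOVER.finditer(line)
    ]


# Made-up draft, for illustration only.
draft = "\n".join([
    "name: acme-data-analyst",
    "- **Time grain**: [DAILY/WEEKLY/MONTHLY]",
    "See [metrics](references/metrics.md)",
    "| Sales | `references/[domain1].md` | Orders |",
])

print(find_leftovers(draft))
# [(2, '[DAILY/WEEKLY/MONTHLY]'), (4, '[domain1]')]
```

The pattern errs toward false positives (for example, bracket-quoted SQL Server identifiers), so review the hits rather than deleting them automatically.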
