# SQL Dialect Reference

Include the appropriate section in generated skills based on the user's data warehouse.
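
One way to automate that selection is sketched here, assuming the file keeps its current layout (a `## Heading` followed by a fenced `markdown` template). The `WAREHOUSE_TO_HEADING` mapping and `extract_dialect_block` function are hypothetical names, not part of any existing tooling.

```python
import re

FENCE = "`" * 3  # a Markdown code fence, built so this snippet can sit inside one

# Hypothetical mapping from a user's warehouse name to a heading in this file.
WAREHOUSE_TO_HEADING = {
    "bigquery": "BigQuery",
    "snowflake": "Snowflake",
    "postgresql": "PostgreSQL / Redshift",
    "redshift": "PostgreSQL / Redshift",
    "databricks": "Databricks / Spark SQL",
    "spark": "Databricks / Spark SQL",
    "mysql": "MySQL",
}


def extract_dialect_block(reference_md: str, warehouse: str) -> str:
    """Hypothetical helper: return the template for the given warehouse."""
    heading = WAREHOUSE_TO_HEADING[warehouse.lower()]
    # Match the heading, then capture the first fenced markdown block after it.
    pattern = re.compile(
        rf"^## {re.escape(heading)}\n.*?^{FENCE}markdown\n(.*?)^{FENCE}$",
        re.DOTALL | re.MULTILINE,
    )
    match = pattern.search(reference_md)
    if match is None:
        raise KeyError(f"no template found under heading {heading!r}")
    return match.group(1)
```

An unknown warehouse name raises `KeyError`, which is safer than silently falling back to the wrong dialect.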

---

## BigQuery

```markdown
## SQL Dialect: BigQuery

- **Table references**: Wrap in backticks: `` `project.dataset.table` ``
- **Safe division**: `SAFE_DIVIDE(a, b)` returns NULL instead of raising an error when `b` is 0
- **Date functions**:
  - `DATE_TRUNC(date_col, MONTH)`
  - `DATE_SUB(date_col, INTERVAL 1 DAY)`
  - `DATE_DIFF(end_date, start_date, DAY)`
- **Column exclusion**: `SELECT * EXCEPT(column_to_exclude)`
- **Arrays**: `UNNEST(array_column)` to flatten
- **Structs**: Access with dot notation `struct_col.field_name`
- **Timestamps**: `TIMESTAMP_TRUNC(ts_col, DAY)`; uses UTC unless a time zone argument is passed
- **String matching**: `LIKE`, `REGEXP_CONTAINS(col, r'pattern')`
- **NULLs in aggregations**: Most aggregate functions ignore NULLs; use `IFNULL()` or `COALESCE()` to substitute a default value
```
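
A minimal sketch of how these BigQuery features combine in one query, assuming a hypothetical table with columns `event_date` (DATE), `conversions`, `visits`, and `tags` (ARRAY of STRING). The function only renders the SQL text; its name and the column names are illustrative.

```python
def bigquery_monthly_rate_sql(project: str, dataset: str, table: str) -> str:
    """Hypothetical helper: monthly conversion rate per tag, last 90 days."""
    # Assumes trusted identifiers; one pair of backticks wraps the full path.
    # event_date, conversions, visits, and tags are hypothetical columns.
    return f"""
SELECT
  DATE_TRUNC(event_date, MONTH) AS month_start,
  tag_name,
  SAFE_DIVIDE(SUM(conversions), SUM(visits)) AS conversion_rate
FROM `{project}.{dataset}.{table}`
CROSS JOIN UNNEST(tags) AS tag_name
WHERE event_date >= DATE_SUB(CURRENT_DATE(), INTERVAL 90 DAY)
GROUP BY month_start, tag_name
""".strip()
```

`CROSS JOIN UNNEST` drops rows whose array is empty or NULL; `LEFT JOIN UNNEST` keeps them.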

---

## Snowflake

```markdown
## SQL Dialect: Snowflake

- **Table references**: `DATABASE.SCHEMA.TABLE` or with quotes for case-sensitive: `"Column_Name"`
- **Safe division**: `DIV0(a, b)` returns 0, `DIV0NULL(a, b)` returns NULL
- **Date functions**:
  - `DATE_TRUNC('MONTH', date_col)`
  - `DATEADD(DAY, -1, date_col)`
  - `DATEDIFF(DAY, start_date, end_date)`
- **Column exclusion**: `SELECT * EXCLUDE (column_to_exclude)`
- **Arrays**: `LATERAL FLATTEN(input => array_column) f` to flatten; access each element with `f.value`
- **Variants/JSON**: Access with colon notation `variant_col:field_name`
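- **Timestamps**: `TIMESTAMP_NTZ` (no time zone), `TIMESTAMP_TZ` (stores a UTC offset), `TIMESTAMP_LTZ` (displayed in the session time zone)
- **String matching**: `LIKE`, `REGEXP_LIKE(col, 'pattern')` (the pattern must match the entire string)
- **Case sensitivity**: Unquoted identifiers are stored and resolved as uppercase; quoted identifiers keep their case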
```
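
A minimal sketch combining Snowflake quoting, date functions, and `FLATTEN`, assuming a hypothetical table with unquoted columns `event_date`, `conversions`, `visits`, and an ARRAY column `tags`. Both function names are illustrative, and the code only renders the SQL text.

```python
def snowflake_quote(name: str) -> str:
    """Hypothetical helper: quote an identifier, doubling embedded quotes."""
    return '"' + name.replace('"', '""') + '"'


def snowflake_monthly_rate_sql(database: str, schema: str, table: str) -> str:
    """Hypothetical helper: monthly conversion rate per tag, last 90 days."""
    # Quoted names are case-sensitive, so pass them exactly as stored.
    path = ".".join(snowflake_quote(part) for part in (database, schema, table))
    # event_date, conversions, visits, and tags are hypothetical columns.
    return f"""
SELECT
  DATE_TRUNC('MONTH', e.event_date) AS month_start,
  f.value::STRING AS tag_name,
  SUM(e.conversions) / NULLIF(SUM(e.visits), 0) AS conversion_rate
FROM {path} e,
  LATERAL FLATTEN(input => e.tags) f
WHERE e.event_date >= DATEADD(DAY, -90, CURRENT_DATE())
GROUP BY 1, 2
""".strip()
```

`NULLIF` is used rather than `DIV0` so that a month with no visits shows NULL instead of a misleading 0% rate. A table created without quotes must be passed in uppercase (`EVENTS`, not `events`).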

---

## PostgreSQL / Redshift

```markdown
## SQL Dialect: PostgreSQL/Redshift

- **Table references**: `schema.table` (lowercase convention)
- **Safe division**: `a / NULLIF(b, 0)` returns NULL when `b` is 0; cast integer operands (e.g. `a::numeric`) to avoid truncating integer division
- **Date functions**:
  - `DATE_TRUNC('month', date_col)`
  - `date_col - INTERVAL '1 day'`
  - `DATE_PART('day', end_date - start_date)`
- **Column selection**: No EXCEPT; must list columns explicitly
- **Arrays**: `UNNEST(array_column)` (PostgreSQL), limited in Redshift
- **JSON**: `json_col->>'field_name'` for text, `json_col->'field_name'` for JSON
- **Timestamps**: `AT TIME ZONE 'UTC'` for timezone conversion
- **String matching**: `LIKE`, `col ~ 'pattern'` for regex
- **Boolean**: Native BOOLEAN type; use `TRUE`/`FALSE`
```
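
A minimal PostgreSQL sketch of these patterns, assuming a hypothetical table with columns `event_date` (date), `conversions` and `visits` (integer), and `tags` (text[]). The function name is illustrative, and the code only renders the SQL text. The `UNNEST` join targets PostgreSQL and would need rewriting for Redshift.

```python
def postgres_monthly_rate_sql(schema: str, table: str) -> str:
    """Hypothetical helper: monthly conversion rate per tag, last 90 days."""
    # Assumes trusted, lowercase identifiers that need no quoting.
    # event_date, conversions, visits, and tags are hypothetical columns.
    return f"""
SELECT
  DATE_TRUNC('month', e.event_date) AS month_start,
  t.tag_name,
  SUM(e.conversions)::numeric / NULLIF(SUM(e.visits), 0) AS conversion_rate
FROM {schema}.{table} AS e
CROSS JOIN LATERAL UNNEST(e.tags) AS t(tag_name)
WHERE e.event_date >= CURRENT_DATE - INTERVAL '90 days'
GROUP BY 1, 2
""".strip()
```

Without the `::numeric` cast, both sums are integers and a rate such as 3 / 10 would truncate to 0.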

---

## Databricks / Spark SQL

```markdown
## SQL Dialect: Databricks/Spark SQL

- **Table references**: `catalog.schema.table` (Unity Catalog) or `schema.table`
- **Safe division**: `a / NULLIF(b, 0)` or `TRY_DIVIDE(a, b)`; both return NULL when `b` is 0
- **Date functions**:
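  - `DATE_TRUNC('MONTH', date_col)` (returns a timestamp; `TRUNC(date_col, 'MONTH')` returns a date)
  - `DATE_SUB(date_col, 1)` (second argument is a number of days)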
  - `DATEDIFF(end_date, start_date)`
- **Column exclusion**: `SELECT * EXCEPT (column_to_exclude)` (Databricks SQL)
- **Arrays**: `EXPLODE(array_column)` to flatten
- **Structs**: Access with dot notation `struct_col.field_name`
- **JSON**: `json_col:field_name` (Databricks) or `GET_JSON_OBJECT(json_col, '$.field_name')`
- **String matching**: `LIKE`, `RLIKE` for regex
- **Delta features**: `DESCRIBE HISTORY`, time travel with `VERSION AS OF`
```
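
A minimal sketch combining `EXPLODE`, `TRY_DIVIDE`, and Delta time travel, assuming a hypothetical Delta table with columns `event_date`, `conversions`, `visits`, and an array column `tags`. The function name and its `version` parameter are illustrative, and the code only renders the SQL text.

```python
from typing import Optional


def databricks_monthly_rate_sql(
    catalog: str, schema: str, table: str, version: Optional[int] = None
) -> str:
    """Hypothetical helper: monthly conversion rate per tag, last 90 days."""
    # Assumes trusted identifiers in the three-part Unity Catalog form.
    source = f"{catalog}.{schema}.{table}"
    if version is not None:
        # Time travel: read the table as it was at this Delta version.
        source += f" VERSION AS OF {int(version)}"
    # event_date, conversions, visits, and tags are hypothetical columns.
    return f"""
SELECT
  DATE_TRUNC('MONTH', event_date) AS month_start,
  tag_name,
  TRY_DIVIDE(SUM(conversions), SUM(visits)) AS conversion_rate
FROM {source}
LATERAL VIEW EXPLODE(tags) t AS tag_name
WHERE event_date >= DATE_SUB(CURRENT_DATE(), 90)
GROUP BY 1, 2
""".strip()
```

`DESCRIBE HISTORY` lists the version numbers that can be passed as `version`.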

---

## MySQL

```markdown
## SQL Dialect: MySQL

- **Table references**: Quote each part with backticks: `` `database`.`table` ``
- **Safe division**: No dedicated function; use `IF(b = 0, NULL, a / b)` or `a / NULLIF(b, 0)`
- **Date functions**:
  - `DATE_FORMAT(date_col, '%Y-%m-01')` to truncate to the month (returns a string; cast to `DATE` if needed)
  - `DATE_SUB(date_col, INTERVAL 1 DAY)`
  - `DATEDIFF(end_date, start_date)`
- **Column selection**: No EXCEPT; must list columns explicitly
- **Arrays**: Limited native support; often stored as JSON
- **JSON**: `JSON_EXTRACT(col, '$.field')` or `col->>'$.field'`
- **Timestamps**: `CONVERT_TZ()` for timezone conversion
- **String matching**: `LIKE`, `REGEXP` for regex
- **Case sensitivity**: By default, table names are case-sensitive on Linux but not on Windows (controlled by `lower_case_table_names`)
```
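
A minimal sketch of these MySQL patterns, assuming MySQL 8.0 or later and a hypothetical table with columns `event_date`, `conversions`, `visits`, and `tags` (a JSON array of strings). It uses `JSON_TABLE` to flatten the array. The function names and the `VARCHAR(64)` width are illustrative, and the code only renders the SQL text.

```python
def mysql_quote(name: str) -> str:
    """Hypothetical helper: quote an identifier, doubling embedded backticks."""
    return "`" + name.replace("`", "``") + "`"


def mysql_monthly_rate_sql(database: str, table: str) -> str:
    """Hypothetical helper: monthly conversion rate per tag, last 90 days."""
    path = f"{mysql_quote(database)}.{mysql_quote(table)}"
    # event_date, conversions, visits, and tags are hypothetical columns.
    # VARCHAR(64) is an assumed maximum tag length.
    return f"""
SELECT
  CAST(DATE_FORMAT(e.event_date, '%Y-%m-01') AS DATE) AS month_start,
  t.tag_name,
  SUM(e.conversions) / NULLIF(SUM(e.visits), 0) AS conversion_rate
FROM {path} AS e,
  JSON_TABLE(e.tags, '$[*]' COLUMNS (tag_name VARCHAR(64) PATH '$')) AS t
WHERE e.event_date >= DATE_SUB(CURRENT_DATE(), INTERVAL 90 DAY)
GROUP BY month_start, t.tag_name
""".strip()
```

Drivers that use `%s` placeholders may require the `%` signs in the format string to be doubled when bound parameters are passed.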

---

## Common Patterns Across Dialects

| Operation | BigQuery | Snowflake | PostgreSQL | Databricks |
|-----------|----------|-----------|------------|------------|
| Current date | `CURRENT_DATE()` | `CURRENT_DATE()` | `CURRENT_DATE` | `CURRENT_DATE()` |
| Current timestamp | `CURRENT_TIMESTAMP()` | `CURRENT_TIMESTAMP()` | `NOW()` | `CURRENT_TIMESTAMP()` |
| String concat | `CONCAT()` or `\|\|` | `CONCAT()` or `\|\|` | `CONCAT()` or `\|\|` | `CONCAT()` or `\|\|` |
| Coalesce | `COALESCE()` | `COALESCE()` | `COALESCE()` | `COALESCE()` |
| Case when | `CASE WHEN` | `CASE WHEN` | `CASE WHEN` | `CASE WHEN` |
| Count distinct | `COUNT(DISTINCT x)` | `COUNT(DISTINCT x)` | `COUNT(DISTINCT x)` | `COUNT(DISTINCT x)` |
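
The shared constructs in this table can be tried locally. This sketch uses SQLite as a stand-in engine (it is not one of the warehouses listed) with a hypothetical `orders` table and made-up sample rows.

```python
import sqlite3


def portable_summary() -> list:
    """Hypothetical demo of COALESCE, ||, CASE WHEN, and COUNT(DISTINCT x)."""
    conn = sqlite3.connect(":memory:")
    try:
        # Hypothetical table and sample data, including NULLs.
        conn.execute(
            "CREATE TABLE orders (region TEXT, customer_id INTEGER, amount INTEGER)"
        )
        conn.executemany(
            "INSERT INTO orders VALUES (?, ?, ?)",
            [("eu", 1, 120), ("eu", 1, 30), ("eu", 2, None), (None, 3, 10)],
        )
        # COALESCE keeps a NULL region from turning the whole label into NULL.
        return conn.execute(
            """
            SELECT
              COALESCE(region, 'unknown') || ':' ||
                CASE WHEN SUM(amount) >= 100 THEN 'high' ELSE 'low' END AS label,
              COUNT(DISTINCT customer_id) AS customers
            FROM orders
            GROUP BY region
            ORDER BY label
            """
        ).fetchall()
    finally:
        conn.close()


print(portable_summary())  # [('eu:high', 2), ('unknown:low', 1)]
```

MySQL differs on one point: `||` means logical OR unless the `PIPES_AS_CONCAT` SQL mode is enabled, so use `CONCAT()` there.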
