---
name: data-visualization
description: Create effective data visualizations with Python (matplotlib, seaborn, plotly). Use when building charts, choosing the right chart type for a dataset, creating publication-quality figures, or applying design principles like accessibility and color theory.
user-invocable: false
---

# Data Visualization Skill

Chart selection guidance, Python visualization code patterns, design principles, and accessibility considerations for creating effective data visualizations.

## Chart Selection Guide

### Choose by Data Relationship

| What You're Showing | Best Chart | Alternatives |
|---|---|---|
| **Trend over time** | Line chart | Area chart (if showing cumulative or composition) |
| **Comparison across categories** | Vertical bar chart | Horizontal bar (many categories), lollipop chart |
| **Ranking** | Horizontal bar chart | Dot plot, slope chart (comparing two periods) |
| **Part-to-whole composition** | Stacked bar chart | Treemap (hierarchical), waffle chart |
| **Composition over time** | Stacked area chart | 100% stacked bar (for proportion focus) |
| **Distribution** | Histogram | Box plot (comparing groups), violin plot, strip plot |
| **Correlation (2 variables)** | Scatter plot | Bubble chart (add 3rd variable as size) |
| **Correlation (many variables)** | Heatmap (correlation matrix) | Pair plot |
| **Geographic patterns** | Choropleth map | Bubble map, hex map |
| **Flow / process** | Sankey diagram | Funnel chart (sequential stages) |
| **Relationship network** | Network graph | Chord diagram |
| **Performance vs. target** | Bullet chart | Gauge (single KPI only) |
| **Multiple KPIs at once** | Small multiples | Dashboard with separate charts |
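
Matplotlib has no dedicated bullet chart function, so here is a minimal sketch that layers bars instead. It assumes exactly three qualitative bands; the `bullet_chart` helper and all values are hypothetical.

```python
import matplotlib.pyplot as plt


def bullet_chart(ax, actual, target, bands):
    """Hypothetical helper: bands holds three ascending upper bounds."""
    greys = ['#BBBBBB', '#D5D5D5', '#EEEEEE']  # lowest band is darkest
    # Draw the widest band first so the narrower bands stay visible on top
    for upper, grey in zip(reversed(bands), reversed(greys)):
        ax.barh(0, upper, height=0.8, color=grey)
    ax.barh(0, actual, height=0.3, color='#0173B2')           # measured value
    ax.vlines(target, -0.3, 0.3, color='black', linewidth=3)  # target marker
    ax.set_xlim(0, max(bands[-1], actual, target))
    ax.set_yticks([])


fig, ax = plt.subplots(figsize=(8, 2))
bullet_chart(ax, actual=72, target=85, bands=[50, 75, 100])  # placeholder values
ax.set_xlabel('Score')
fig.tight_layout()
```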

### When NOT to Use Certain Charts

- **Pie charts**: Avoid unless <6 categories and exact proportions matter less than rough comparison. Humans are bad at comparing angles. Use bar charts instead.
- **3D charts**: Never. They distort perception and add no information.
- **Dual-axis charts**: Use cautiously. They can mislead by implying correlation. Clearly label both axes if used.
- **Stacked bar (many categories)**: Hard to compare middle segments. Use small multiples or grouped bars instead.
- **Donut charts**: Slightly better than pie charts but same fundamental issues. Use for single KPI display at most.
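
One way to avoid a dual-axis chart is to stack two panels that share the x-axis, so each metric keeps its own labeled scale. A minimal sketch; the metric names and values are placeholders.

```python
import matplotlib.pyplot as plt

# Placeholder data for illustration only
months = ['Jan', 'Feb', 'Mar', 'Apr']
revenue = [120, 135, 128, 150]
conversion = [2.1, 2.4, 2.2, 2.6]

# sharex keeps the months aligned; each panel has an independent y-axis
fig, (ax_top, ax_bottom) = plt.subplots(2, 1, figsize=(10, 6), sharex=True)

ax_top.plot(months, revenue, color='#0173B2', linewidth=2)
ax_top.set_ylabel('Revenue (thousands)')

ax_bottom.plot(months, conversion, color='#DE8F05', linewidth=2)
ax_bottom.set_ylabel('Conversion (%)')
ax_bottom.set_xlabel('Month')

fig.tight_layout()
```

Because the lines never overlap, there are no crossing points for the reader to misread as meaningful.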

## Python Visualization Code Patterns

### Setup and Style

```python
import matplotlib.pyplot as plt
import matplotlib.ticker as mticker
import seaborn as sns
import pandas as pd
import numpy as np

# Professional style setup (this style name requires matplotlib >= 3.6)
plt.style.use('seaborn-v0_8-whitegrid')
plt.rcParams.update({
    'figure.figsize': (10, 6),
    'figure.dpi': 150,
    'font.size': 11,
    'axes.titlesize': 14,
    'axes.titleweight': 'bold',
    'axes.labelsize': 11,
    'xtick.labelsize': 10,
    'ytick.labelsize': 10,
    'legend.fontsize': 10,
    'figure.titlesize': 16,
})

# Colorblind-friendly palettes
PALETTE_CATEGORICAL = ['#4C72B0', '#DD8452', '#55A868', '#C44E52', '#8172B3', '#937860']
PALETTE_SEQUENTIAL = 'YlOrRd'
PALETTE_DIVERGING = 'RdBu_r'
```
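
The patterns in this section expect a DataFrame named `df`. To try the ones that use `date`, `category`, and `value` columns without real data, a synthetic long-format frame like this sketch should work; the category names, base levels, and date range are made up.

```python
import numpy as np
import pandas as pd

rng = np.random.default_rng(42)
dates = pd.date_range('2024-01-01', periods=12, freq='MS')  # month starts

# Synthetic random walks: one row per (category, date); names are placeholders
df = pd.concat(
    [
        pd.DataFrame({
            'date': dates,
            'category': name,
            'value': base + rng.normal(0, 5, len(dates)).cumsum(),
        })
        for name, base in [('North', 100), ('South', 80), ('West', 60)]
    ],
    ignore_index=True,
)
```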

### Line Chart (Time Series)

```python
fig, ax = plt.subplots(figsize=(10, 6))

for label, group in df.groupby('category'):
    ax.plot(group['date'], group['value'], label=label, linewidth=2)

ax.set_title('Metric Trend by Category', fontweight='bold')
ax.set_xlabel('Date')
ax.set_ylabel('Value')
ax.legend(loc='upper left', frameon=True)
ax.spines['top'].set_visible(False)
ax.spines['right'].set_visible(False)

# Format dates on x-axis
fig.autofmt_xdate()

plt.tight_layout()
plt.savefig('trend_chart.png', dpi=150, bbox_inches='tight')
```

### Bar Chart (Comparison)

```python
fig, ax = plt.subplots(figsize=(10, 6))

# Sort by value for easy reading
df_sorted = df.sort_values('metric', ascending=True)

bars = ax.barh(df_sorted['category'], df_sorted['metric'], color=PALETTE_CATEGORICAL[0])

# Add value labels
for bar in bars:
    width = bar.get_width()
    ax.text(width + 0.5, bar.get_y() + bar.get_height()/2,
            f'{width:,.0f}', ha='left', va='center', fontsize=10)

ax.set_title('Metric by Category (Ranked)', fontweight='bold')
ax.set_xlabel('Metric Value')
ax.spines['top'].set_visible(False)
ax.spines['right'].set_visible(False)

plt.tight_layout()
plt.savefig('bar_chart.png', dpi=150, bbox_inches='tight')
```

### Histogram (Distribution)

```python
fig, ax = plt.subplots(figsize=(10, 6))

ax.hist(df['value'], bins=30, color=PALETTE_CATEGORICAL[0], edgecolor='white', alpha=0.8)

# Add mean and median lines
mean_val = df['value'].mean()
median_val = df['value'].median()
ax.axvline(mean_val, color='red', linestyle='--', linewidth=1.5, label=f'Mean: {mean_val:,.1f}')
ax.axvline(median_val, color='green', linestyle='--', linewidth=1.5, label=f'Median: {median_val:,.1f}')

ax.set_title('Distribution of Values', fontweight='bold')
ax.set_xlabel('Value')
ax.set_ylabel('Frequency')
ax.legend()
ax.spines['top'].set_visible(False)
ax.spines['right'].set_visible(False)

plt.tight_layout()
plt.savefig('histogram.png', dpi=150, bbox_inches='tight')
```

### Heatmap

```python
fig, ax = plt.subplots(figsize=(10, 8))

# Pivot data for heatmap format
pivot = df.pivot_table(index='row_dim', columns='col_dim', values='metric', aggfunc='sum')

sns.heatmap(pivot, annot=True, fmt=',.0f', cmap='YlOrRd',
            linewidths=0.5, ax=ax, cbar_kws={'label': 'Metric Value'})

ax.set_title('Metric by Row Dimension and Column Dimension', fontweight='bold')
ax.set_xlabel('Column Dimension')
ax.set_ylabel('Row Dimension')

plt.tight_layout()
plt.savefig('heatmap.png', dpi=150, bbox_inches='tight')
```

### Small Multiples

```python
categories = df['category'].unique()
n_cats = len(categories)
n_cols = min(3, n_cats)
n_rows = (n_cats + n_cols - 1) // n_cols

fig, axes = plt.subplots(n_rows, n_cols, figsize=(5*n_cols, 4*n_rows), sharex=True, sharey=True)
axes = axes.flatten() if n_cats > 1 else [axes]

for i, cat in enumerate(categories):
    ax = axes[i]
    subset = df[df['category'] == cat]
    ax.plot(subset['date'], subset['value'], color=PALETTE_CATEGORICAL[i % len(PALETTE_CATEGORICAL)])
    ax.set_title(cat, fontsize=12)
    ax.spines['top'].set_visible(False)
    ax.spines['right'].set_visible(False)

# Hide empty subplots
for j in range(i+1, len(axes)):
    axes[j].set_visible(False)

fig.suptitle('Trends by Category', fontsize=14, fontweight='bold', y=1.02)
plt.tight_layout()
plt.savefig('small_multiples.png', dpi=150, bbox_inches='tight')
```

### Number Formatting Helpers

```python
def format_number(val, format_type='number'):
    """Format numbers for chart labels."""
    if format_type == 'currency':
        if abs(val) >= 1e9:
            return f'${val/1e9:.1f}B'
        elif abs(val) >= 1e6:
            return f'${val/1e6:.1f}M'
        elif abs(val) >= 1e3:
            return f'${val/1e3:.1f}K'
        else:
            return f'${val:,.0f}'
    elif format_type == 'percent':
        return f'{val:.1f}%'
    elif format_type == 'number':
        if abs(val) >= 1e9:
            return f'{val/1e9:.1f}B'
        elif abs(val) >= 1e6:
            return f'{val/1e6:.1f}M'
        elif abs(val) >= 1e3:
            return f'{val/1e3:.1f}K'
        else:
            return f'{val:,.0f}'
    return str(val)

# Usage with axis formatter
ax.yaxis.set_major_formatter(mticker.FuncFormatter(lambda x, p: format_number(x, 'currency')))
```

### Interactive Charts with Plotly

```python
import plotly.express as px
import plotly.graph_objects as go

# Simple interactive line chart
fig = px.line(df, x='date', y='value', color='category',
              title='Interactive Metric Trend',
              labels={'value': 'Metric Value', 'date': 'Date'})
fig.update_layout(hovermode='x unified')
fig.write_html('interactive_chart.html')
fig.show()

# Interactive scatter with hover data
fig = px.scatter(df, x='metric_a', y='metric_b', color='category',
                 size='size_metric', hover_data=['name', 'detail_field'],
                 title='Correlation Analysis')
fig.show()
```

## Design Principles

### Color

- **Use color purposefully**: Color should encode data, not decorate
- **Highlight the story**: Use a bright accent color for the key insight; grey everything else
- **Sequential data**: Use a single-hue gradient (light to dark) for ordered values
- **Diverging data**: Use a two-hue gradient with neutral midpoint for data with a meaningful center
- **Categorical data**: Use distinct hues; beyond 6-8, readers struggle to tell them apart
- **Avoid red/green only**: About 8% of men have red-green color blindness. Use blue/orange as the primary pair
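
A minimal sketch of two of these rules: one accent color against grey, and a diverging colormap whose neutral midpoint sits at zero. The `highlight_colors` helper, region names, and values are hypothetical.

```python
import matplotlib.pyplot as plt
import numpy as np


def highlight_colors(labels, focus, accent='#0173B2', muted='#BBBBBB'):
    """Hypothetical helper: accent color for the focus label, grey for the rest."""
    return [accent if label == focus else muted for label in labels]


# Placeholder data
regions = ['North', 'South', 'East', 'West']
sales = [42, 35, 61, 28]
change = np.array([[-2.0, 1.0], [4.0, 8.0]])

fig, (ax_bar, ax_map) = plt.subplots(1, 2, figsize=(10, 4))
colors = highlight_colors(regions, focus='East')
ax_bar.bar(regions, sales, color=colors)

# Symmetric limits put zero at the colormap's neutral midpoint
limit = np.abs(change).max()
image = ax_map.imshow(change, cmap='RdBu_r', vmin=-limit, vmax=limit)
fig.colorbar(image, ax=ax_map, label='Change')
fig.tight_layout()
```

Without the symmetric limits, the neutral color would fall halfway between the data's minimum and maximum, and some positive values would be drawn in the negative hue.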

### Typography

- **Title states the insight**: "Revenue grew 23% YoY" beats "Revenue by Month"
- **Subtitle adds context**: Date range, filters applied, data source
- **Axis labels are readable**: Avoid rotating tick labels 90 degrees; shorten or wrap them instead
- **Data labels add precision**: Use them on key points, not on every bar
- **Annotations direct attention**: Call out specific points with short text
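
These rules can be sketched on one chart: a headline computed from the data, a subtitle for context, wrapped tick labels, and a single annotation. The segment names, values, and subtitle text are placeholders.

```python
import textwrap

import matplotlib.pyplot as plt

# Placeholder data
labels = ['Enterprise software', 'Professional services', 'Hardware resale']
values = [50, 30, 20]

top = values.index(max(values))
headline = f'{labels[top]} drives {values[top] / sum(values):.0%} of revenue'
wrapped = [textwrap.fill(label, width=12) for label in labels]  # wrap, don't rotate

fig, ax = plt.subplots(figsize=(10, 6))
positions = list(range(len(labels)))
ax.bar(positions, values, color='#0173B2')
ax.set_xticks(positions)
ax.set_xticklabels(wrapped)
ax.set_ylabel('Revenue (millions)')

fig.suptitle(headline, fontsize=14, fontweight='bold')  # the insight
ax.set_title('Date range, filters, and source go here', fontsize=11, fontweight='normal')

# Point an arrow at the top of the largest bar
ax.annotate('Largest segment', xy=(top, values[top]), xytext=(top + 0.6, values[top] * 0.9),
            arrowprops={'arrowstyle': '->'})
fig.tight_layout()
```

Deriving the headline from the data keeps it from going stale when the numbers are refreshed.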

### Layout

- **Reduce chart junk**: Remove gridlines, borders, and backgrounds that don't carry information
- **Sort meaningfully**: Sort categories by value (not alphabetically) unless they have a natural order (months, stages)
- **Appropriate aspect ratio**: Make time series wider than tall (2:1 to 3:1); comparisons can be squarer
- **White space is good**: Don't cram charts together. Give each visualization room to breathe
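
A minimal sketch of the sorting rule, assuming pandas 1.1 or later (for the `key` argument). The `order_categories` helper, column names, and funnel stages are hypothetical.

```python
import pandas as pd


def order_categories(df, category_col, value_col, natural_order=None):
    """Hypothetical helper: use the natural order if given, else largest value first."""
    if natural_order is None:
        return df.sort_values(value_col, ascending=False)
    rank = {name: i for i, name in enumerate(natural_order)}
    # Categories missing from natural_order map to NaN and sort last
    return df.sort_values(category_col, key=lambda col: col.map(rank))


# Placeholder data
funnel = pd.DataFrame({'stage': ['Trial', 'Paid', 'Visit'], 'days': [14, 30, 2]})
by_value = order_categories(funnel, 'stage', 'days')
by_stage = order_categories(funnel, 'stage', 'days', natural_order=['Visit', 'Trial', 'Paid'])
```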

### Accuracy

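- **Bar charts start at zero**: Always. With an axis starting at 90, a bar of 100 looks twice as tall as a bar of 95, though they differ by about 5%
- **Line charts can have non-zero baselines**: Lines encode value by position rather than length, so zoom in when small variations are what matter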
- **Consistent scales across panels**: When comparing multiple charts, use the same axis range
- **Show uncertainty**: Error bars, confidence intervals, or ranges when data is uncertain
- **Label your axes**: Never make the reader guess what the numbers mean
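
A minimal sketch combining a zero baseline with error bars. It assumes samples large enough for a normal-approximation 95% confidence interval on the mean; the `mean_ci` helper, group names, and simulated values are hypothetical.

```python
import matplotlib.pyplot as plt
import numpy as np


def mean_ci(values, z=1.96):
    """Hypothetical helper: mean and half-width of a normal-approximation CI."""
    values = np.asarray(values, dtype=float)
    standard_error = values.std(ddof=1) / np.sqrt(len(values))
    return values.mean(), z * standard_error


# Simulated data for illustration only
rng = np.random.default_rng(0)
samples = {'Control': rng.normal(95, 10, 200), 'Variant': rng.normal(100, 10, 200)}
means, half_widths = zip(*(mean_ci(v) for v in samples.values()))

fig, ax = plt.subplots(figsize=(6, 5))
ax.bar(list(samples), means, yerr=half_widths, capsize=4, color='#0173B2')
ax.set_ylim(bottom=0)  # bar length stays proportional to the value
ax.set_ylabel('Mean score (error bars: 95% CI)')
fig.tight_layout()
```

For small samples, a t-based or bootstrap interval is the safer choice. Either way, say on the chart what the error bars represent.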

## Accessibility Considerations

### Color Blindness

- Never rely on color alone to distinguish data series
- Add pattern fills, different line styles (solid, dashed, dotted), or direct labels
- Test with a colorblind simulator (e.g., Coblis, Sim Daltonism)
- Use the colorblind-friendly palette: `sns.color_palette("colorblind")`
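
A minimal sketch of redundant encoding: each series gets its own color, line style, and direct label, so the chart still reads if the colors are indistinguishable. Series names and values are placeholders.

```python
from itertools import cycle

import matplotlib.pyplot as plt

# Placeholder data
x = [1, 2, 3, 4]
series = {'North': [3, 4, 6, 8], 'South': [2, 3, 3, 5], 'West': [4, 3, 2, 2]}

colors = cycle(['#0173B2', '#DE8F05', '#029E73'])  # from seaborn's "colorblind" palette
styles = cycle(['-', '--', ':'])

fig, ax = plt.subplots(figsize=(10, 5))
for (name, y), color, style in zip(series.items(), colors, styles):
    ax.plot(x, y, color=color, linestyle=style, linewidth=2)
    # Label the last point directly instead of relying on a legend
    ax.annotate(name, xy=(x[-1], y[-1]), xytext=(6, 0),
                textcoords='offset points', va='center')

ax.set_xlim(right=x[-1] + 0.5)  # leave room for the labels
fig.tight_layout()
```

Direct labels can collide when series end at similar values; fall back to a legend in that case.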

### Screen Readers

- Include alt text describing the chart's key finding
- Provide a data table alternative alongside the visualization
- Use semantic titles and labels
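
For charts published as HTML, one option is to emit the image, its alt text, and the data table together. A minimal sketch; the `accessible_figure` helper, alt text, and rows are hypothetical.

```python
from html import escape


def accessible_figure(image_src, alt_text, headers, rows):
    """Hypothetical helper: chart image with alt text, followed by its data table."""
    # scope="col" marks each header cell as the header for its column
    head = ''.join(f'<th scope="col">{escape(str(h))}</th>' for h in headers)
    body = ''.join(
        '<tr>' + ''.join(f'<td>{escape(str(cell))}</td>' for cell in row) + '</tr>'
        for row in rows
    )
    return (
        f'<figure><img src="{escape(image_src)}" alt="{escape(alt_text)}"></figure>'
        f'<table><thead><tr>{head}</tr></thead><tbody>{body}</tbody></table>'
    )


# Placeholder content: the alt text states the finding, not just the chart type
markup = accessible_figure(
    'bar_chart.png',
    'Bar chart: R&D is the largest category at 40',
    headers=['Category', 'Metric'],
    rows=[('R&D', 40), ('Sales', 25)],
)
```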

### General Accessibility

- Ensure sufficient contrast with the background (WCAG AA: 4.5:1 for normal text, 3:1 for graphical elements)
- Use at least 10pt text for labels and 12pt for titles
- Avoid conveying information only through spatial position (add labels)
- Check printing: does the chart work in black and white?
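
Contrast can be measured rather than eyeballed. This sketch follows the WCAG relative luminance and contrast ratio formulas and assumes opaque `#RRGGBB` colors; the function names are hypothetical.

```python
def relative_luminance(hex_color):
    """Hypothetical helper: WCAG relative luminance of an opaque '#RRGGBB' color."""
    channels = [int(hex_color[i:i + 2], 16) / 255 for i in (1, 3, 5)]
    # Convert gamma-encoded sRGB values to linear light
    r, g, b = (
        c / 12.92 if c <= 0.04045 else ((c + 0.055) / 1.055) ** 2.4
        for c in channels
    )
    return 0.2126 * r + 0.7152 * g + 0.0722 * b


def contrast_ratio(color_a, color_b):
    """Hypothetical helper: ratio from 1 (identical) to 21 (black on white)."""
    darker, lighter = sorted((relative_luminance(color_a), relative_luminance(color_b)))
    return (lighter + 0.05) / (darker + 0.05)


# Flag candidate colors that fall below 3:1 against a white background
candidates = ['#0173B2', '#BBBBBB', '#000000']
too_faint = [c for c in candidates if contrast_ratio(c, '#FFFFFF') < 3]
```

The same ratio between two series colors is a rough print check: a value near 1 means they become nearly the same grey in black and white.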

### Accessibility Checklist

Before sharing a visualization:
- [ ] Chart works without color (patterns, labels, or line styles differentiate series)
- [ ] Text is readable at standard zoom level
- [ ] Title describes the insight, not just the data
- [ ] Axes are labeled with units
- [ ] Legend is clear and positioned without obscuring data
- [ ] Data source and date range are noted
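
Part of this checklist is mechanical and can be scripted. A minimal sketch for a single matplotlib `Axes` with a centered title; `audit_axes` and its messages are hypothetical, and it cannot judge whether a title states an insight or a legend hides data.

```python
import matplotlib.pyplot as plt


def audit_axes(ax, min_label_pt=10, min_title_pt=12):
    """Hypothetical helper: list the checklist problems a script can detect."""
    problems = []
    if not ax.get_title():
        problems.append('missing title')
    elif ax.title.get_fontsize() < min_title_pt:
        problems.append('title too small')
    for name, label in (('x', ax.xaxis.label), ('y', ax.yaxis.label)):
        if not label.get_text():
            problems.append(f'missing {name}-axis label')
        elif label.get_fontsize() < min_label_pt:
            problems.append(f'{name}-axis label too small')
    # Lines with the same style and marker can only be told apart by color or label
    looks = [(line.get_linestyle(), str(line.get_marker())) for line in ax.get_lines()]
    if len(set(looks)) < len(looks):
        problems.append('lines share a style and marker')
    return problems


# Placeholder draft chart: no y-axis label, two solid lines
fig, ax = plt.subplots()
ax.plot([1, 2, 3], [1, 2, 3])
ax.plot([1, 2, 3], [3, 2, 1])
ax.set_title('Series cross at step 2', fontsize=14)
ax.set_xlabel('Step', fontsize=11)
issues = audit_axes(ax)
```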
