---
name: explore-data
description: Profile and explore a dataset to understand its shape, quality, and patterns. Use when encountering a new table or file, checking null rates and column distributions, spotting data quality issues like duplicates or suspicious values, or deciding which dimensions and metrics to analyze.
argument-hint: "<table or file>"
---

# /explore-data - Profile and Explore a Dataset

> If you see unfamiliar placeholders or need to check which tools are connected, see [CONNECTORS.md](../../CONNECTORS.md).

Generate a comprehensive data profile for a table or uploaded file. Understand its shape, quality, and patterns before diving into analysis.

## Usage

```
/explore-data <table_name or file>
```

## Workflow

### 1. Access the Data

**If a data warehouse MCP server is connected:**

1. Resolve the table name (handle schema prefixes, suggest matches if ambiguous)
2. Query table metadata: column names, types, descriptions if available
3. Run profiling queries against the live data

**If a file is provided (CSV, Excel, Parquet, JSON):**

1. Read the file and load it into a working dataset
2. Infer column types from the data

**If neither:**

1. Ask the user to provide a table name (with their warehouse connected) or upload a file
2. If they describe a table schema, provide guidance on what profiling queries to run
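
For the file path above, type inference can be as simple as trying progressively looser parsers. A minimal sketch for CSV input, assuming ISO-formatted dates and `true`/`false` literals; the function names are hypothetical:

```python
import csv
import io
from datetime import date


def infer_type(values):
    """Return the first type that every non-empty value parses as."""
    present = [v.strip() for v in values if v.strip()]
    if not present:
        return "empty"
    # Assumption: only the literals true/false (any case) count as booleans.
    if all(v.lower() in {"true", "false"} for v in present):
        return "boolean"
    # Narrowest parser first. Assumption: dates are ISO formatted (YYYY-MM-DD).
    parsers = (("integer", int), ("float", float), ("date", date.fromisoformat))
    for name, parse in parsers:
        try:
            for v in present:
                parse(v)
        except ValueError:
            continue
        return name
    return "string"


def infer_csv_types(text):
    """Map each CSV header to its inferred type (hypothetical helper)."""
    reader = csv.DictReader(io.StringIO(text))
    rows = list(reader)
    # Short rows yield None for missing fields; treat those as empty.
    return {col: infer_type([r[col] or "" for r in rows]) for col in reader.fieldnames}
```

Treat the result as a first guess: codes with leading zeros (such as postal codes) parse as integers but should usually stay strings.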

### 2. Understand Structure

Before analyzing any data, understand its structure:

**Table-level questions:**
- How many rows and columns?
- What is the grain (one row per what)?
- What is the primary key? Is it unique?
- When was the data last updated?
- How far back does the data go?

**Column classification** -- categorize each column as one of:
- **Identifier**: Unique keys, foreign keys, entity IDs
- **Dimension**: Categorical attributes for grouping/filtering (status, type, region, category)
- **Metric**: Quantitative values for measurement (revenue, count, duration, score)
- **Temporal**: Dates and timestamps (created_at, updated_at, event_date)
- **Text**: Free-form text fields (description, notes, name)
- **Boolean**: True/false flags
- **Structural**: JSON, arrays, nested structures
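
One possible first-pass heuristic for these categories, assuming lowercase type names and an `_id` naming convention for keys. The `classify_column` helper is hypothetical, and the 50-value cutoff is borrowed from the dimension guidance in step 6:

```python
def classify_column(name, dtype, distinct_count):
    """Guess a column's category from its name, type, and cardinality."""
    name = name.lower()
    # Assumption: dtype has been normalized to these lowercase names.
    if dtype in {"json", "array", "struct"}:
        return "Structural"
    if dtype == "boolean":
        return "Boolean"
    if dtype in {"date", "timestamp"}:
        return "Temporal"
    # Check key naming before numeric types so numeric IDs are not seen as metrics.
    # Assumption: keys are named "id" or end in "_id".
    if name == "id" or name.endswith("_id"):
        return "Identifier"
    if dtype in {"integer", "float"}:
        return "Metric"
    # Remaining columns are strings: few distinct values suggests a dimension.
    return "Dimension" if distinct_count <= 50 else "Text"
```

Review the guesses by hand; a numeric status code, for example, would be labeled a metric here.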

### 3. Generate Data Profile

Run the following profiling checks:

**Table-level metrics:**
- Total row count
- Column count and breakdown by type
- Approximate table size (if available from metadata)
- Date range coverage (min/max of date columns)

**All columns:**
- Null count and null rate
- Distinct count and cardinality ratio (distinct / total)
- Most common values (top 5-10 with frequencies)
- Least common values (bottom 5 to spot anomalies)
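
A minimal sketch of these per-column checks for data already loaded in memory, assuming nulls are represented as `None` and are excluded from the distinct count (`profile_column` is a hypothetical name):

```python
from collections import Counter


def profile_column(values, top_n=5):
    """Null, cardinality, and frequency stats for one column."""
    total = len(values)
    # Assumption: None marks a null and is not counted as a distinct value.
    counts = Counter(v for v in values if v is not None)
    nulls = total - sum(counts.values())
    ranked = counts.most_common()  # (value, count) pairs, most frequent first
    return {
        "null_count": nulls,
        "null_rate": nulls / total if total else 0.0,
        "distinct_count": len(counts),
        "cardinality_ratio": len(counts) / total if total else 0.0,
        "most_common": ranked[:top_n],
        "least_common": ranked[::-1][:top_n],
    }
```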

**Numeric columns (metrics):**
```
min, max, mean, median (p50)
standard deviation
percentiles: p1, p5, p25, p75, p95, p99
zero count
negative count (if unexpected)
```
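
These numeric stats might be computed as follows. This sketch assumes at least two non-null values and picks linearly interpolated percentiles and the sample standard deviation; warehouse functions may use different conventions:

```python
import statistics


def profile_numeric(values):
    """Summary stats for a numeric column (hypothetical helper)."""
    data = [v for v in values if v is not None]  # assumes len(data) >= 2
    # 99 interpolated cut points; cuts[k - 1] is the k-th percentile.
    cuts = statistics.quantiles(data, n=100, method="inclusive")
    return {
        "min": min(data),
        "max": max(data),
        "mean": statistics.fmean(data),
        "median": statistics.median(data),
        "stdev": statistics.stdev(data),  # sample standard deviation
        "percentiles": {p: cuts[p - 1] for p in (1, 5, 25, 75, 95, 99)},
        "zero_count": sum(v == 0 for v in data),
        "negative_count": sum(v < 0 for v in data),
    }
```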

**String columns (dimensions, text):**
```
min length, max length, avg length
empty string count
pattern analysis (do values follow a format?)
case consistency (all upper, all lower, mixed?)
leading/trailing whitespace count
```
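
One way to run the string checks is to reduce each value to a "shape" (letters become `A`, digits become `9`) and count the shapes. The masking scheme and helper names below are illustrative assumptions:

```python
import re
from collections import Counter


def shape(s):
    """Mask digits as 9 and ASCII letters as A (assumed masking scheme)."""
    return re.sub(r"[A-Za-z]", "A", re.sub(r"\d", "9", s))


def case_of(s):
    """Label a value as upper, lower, mixed, or having no letters."""
    if not any(c.isalpha() for c in s):
        return "none"
    if s.isupper():
        return "upper"
    return "lower" if s.islower() else "mixed"


def profile_strings(values):
    data = [v for v in values if v is not None]  # assumes at least one value
    lengths = [len(s) for s in data]
    return {
        "min_length": min(lengths),
        "max_length": max(lengths),
        "avg_length": sum(lengths) / len(lengths),
        "empty_count": lengths.count(0),
        "patterns": Counter(shape(s) for s in data),
        "cases": Counter(case_of(s) for s in data),
        "whitespace_count": sum(s != s.strip() for s in data),
    }
```

If one shape covers most rows, the rare shapes are the values to inspect first.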

**Date/timestamp columns:**
```
min date, max date
null dates
future dates (if unexpected)
distribution by month/week
gaps in time series
```
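
A sketch of the date checks, assuming the series is expected to have data every day; `today` is passed in so results are reproducible, and `profile_dates` is a hypothetical name:

```python
from collections import Counter
from datetime import date, timedelta


def profile_dates(values, today):
    """Range, null, future, monthly, and gap stats for a date column."""
    present = [v for v in values if v is not None]  # assumes at least one date
    days = sorted(set(present))
    one_day = timedelta(days=1)  # assumption: a daily series is expected
    # Each gap is reported as (first missing day, last missing day).
    gaps = [(a + one_day, b - one_day) for a, b in zip(days, days[1:]) if b - a > one_day]
    return {
        "min": days[0],
        "max": days[-1],
        "null_count": len(values) - len(present),
        "future_count": sum(d > today for d in present),
        "by_month": Counter(d.strftime("%Y-%m") for d in present),
        "gaps": gaps,
    }


# Usage with made-up dates: January 3-4 are missing.
example = profile_dates(
    [date(2024, 1, 1), date(2024, 1, 2), date(2024, 1, 5), None],
    today=date(2024, 1, 4),
)
```

For business-day data, weekends will show up as gaps and should be filtered out.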

**Boolean columns:**
```
true count, false count, null count
true rate
```
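
The true rate depends on whether nulls are in the denominator. This small sketch assumes they are excluded, so state whichever convention you use in the profile:

```python
def profile_boolean(values):
    """Counts and true rate for a boolean column (hypothetical helper)."""
    true_count = sum(v is True for v in values)
    false_count = sum(v is False for v in values)
    known = true_count + false_count
    return {
        "true_count": true_count,
        "false_count": false_count,
        "null_count": sum(v is None for v in values),
        # Assumption: nulls are left out of the denominator.
        "true_rate": true_count / known if known else None,
    }
```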

**Present the profile as a clean summary table**, grouped by column type (dimensions, metrics, dates, IDs).

### 4. Identify Data Quality Issues

Apply the quality assessment framework below. Flag potential problems:

- **High null rates**: Columns with >5% nulls (warn), >20% nulls (alert)
- **Low cardinality surprises**: Columns that should be high-cardinality but aren't (e.g., a "user_id" with only 50 distinct values)
- **High cardinality surprises**: Columns that should be categorical but have too many distinct values
- **Suspicious values**: Negative amounts where only positive values are expected, future dates in historical data, obvious placeholder values (e.g., "N/A", "TBD", "test", "999999")
- **Duplicate detection**: Check if there's a natural key and whether it has duplicates
- **Distribution skew**: Extremely skewed numeric distributions that could affect averages
- **Encoding issues**: Mixed case in categorical fields, trailing whitespace, inconsistent formats
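
A minimal sketch of three of these flags (null rates, duplicate keys, and placeholders), using the thresholds and placeholder examples listed above. Rows are assumed to be dicts, and the helper names are hypothetical:

```python
from collections import Counter

PLACEHOLDERS = {"n/a", "tbd", "test", "999999"}  # examples from the list above


def null_severity(values):
    """Return 'alert' above 20% nulls, 'warn' above 5%, otherwise None."""
    rate = sum(v is None for v in values) / len(values)  # assumes non-empty input
    if rate > 0.20:
        return "alert"
    return "warn" if rate > 0.05 else None


def duplicate_keys(rows, key_columns):
    """Map each natural-key value that appears more than once to its count."""
    counts = Counter(tuple(row[c] for c in key_columns) for row in rows)
    return {key: n for key, n in counts.items() if n > 1}


def placeholder_count(values):
    """Count values matching a placeholder, ignoring case and outer whitespace."""
    return sum(str(v).strip().lower() in PLACEHOLDERS for v in values if v is not None)
```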

### 5. Discover Relationships and Patterns

After profiling individual columns, look for:

- **Foreign key candidates**: ID columns that might link to other tables
- **Hierarchies**: Columns that form natural drill-down paths (country > state > city)
- **Correlations**: Numeric columns that move together
- **Derived columns**: Columns that appear to be computed from others
- **Redundant columns**: Columns with identical or near-identical information
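
Foreign key candidates and hierarchies can both be tested mechanically. A sketch, assuming a value-containment test for keys and a functional-dependency test for hierarchies (both helper names are hypothetical):

```python
def containment(child_values, parent_values):
    """Share of distinct non-null child values found in the parent column."""
    child = {v for v in child_values if v is not None}
    if not child:
        return 0.0
    return len(child & set(parent_values)) / len(child)


def rolls_up_to(rows, child, parent):
    """True if each child value maps to exactly one parent value."""
    seen = {}
    for row in rows:
        # setdefault returns the parent first recorded for this child value.
        if seen.setdefault(row[child], row[parent]) != row[parent]:
            return False
    return True
```

Containment near 1.0 suggests a foreign key, though small integer columns can match by coincidence. If two columns roll up to each other in both directions, they are likely redundant. Names reused across parents (the same city name in two states) fail the roll-up test even in a valid hierarchy.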

### 6. Suggest Interesting Dimensions and Metrics

Based on the column profile, recommend:

- **Best dimension columns** for slicing data (categorical columns with reasonable cardinality, 3-50 values)
- **Key metric columns** for measurement (numeric columns with meaningful distributions)
- **Time columns** suitable for trend analysis
- **Natural groupings** or hierarchies apparent in the data
- **Potential join keys** linking to other tables (ID columns, foreign keys)

### 7. Recommend Follow-Up Analyses

Suggest 3-5 specific analyses the user could run next:

- "Trend analysis on [metric] by [time_column] grouped by [dimension]"
- "Distribution deep-dive on [skewed_column] to understand outliers"
- "Data quality investigation on [problematic_column]"
- "Correlation analysis between [metric_a] and [metric_b]"
- "Cohort analysis using [date_column] and [status_column]"

## Output Format

```
## Data Profile: [table_name]

### Overview
- Rows: 2,340,891
- Columns: 23 (8 dimensions, 6 metrics, 4 dates, 5 IDs)
- Date range: 2021-03-15 to 2024-01-22

### Column Details
[summary table]

### Data Quality Issues
[flagged issues with severity]

### Recommended Explorations
[numbered list of suggested follow-up analyses]
```

---

## Quality Assessment Framework

### Completeness Score

Rate each column:
- **Complete** (>99% non-null): Green
- **Mostly complete** (95-99%): Yellow -- investigate the nulls
- **Incomplete** (80-95%): Orange -- understand why and whether it matters
- **Sparse** (<80%): Red -- may not be usable without imputation
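
The bands above can be sketched as a small function. It assumes exactly 95% is Yellow and exactly 80% is Orange, which lines up with the >5% and >20% null thresholds in step 4:

```python
def completeness(non_null_count, row_count):
    """Return (label, color) for a column (hypothetical helper)."""
    pct = 100 * non_null_count / row_count  # assumes row_count > 0
    if pct > 99:
        return "Complete", "Green"
    if pct >= 95:  # assumption: 95% falls in the higher band
        return "Mostly complete", "Yellow"
    if pct >= 80:
        return "Incomplete", "Orange"
    return "Sparse", "Red"
```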

### Consistency Checks

Look for:
- **Value format inconsistency**: Same concept represented differently ("USA", "US", "United States", "us")
- **Type inconsistency**: Numbers stored as strings, dates in various formats
- **Referential integrity violations**: Foreign keys that don't match any parent record
- **Business rule violations**: Negative quantities, end dates before start dates, percentages > 100
- **Cross-column inconsistency**: `status` is "completed" but `completed_at` is null
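
Many of these checks reduce to counting violating rows. A runnable sketch using an in-memory SQLite database; the `users` and `orders` tables, their columns, and the rows are made up for illustration:

```python
import sqlite3

# Each query counts rows that break a rule; table and column names are hypothetical.
CHECKS = {
    "orphan_user_id": """
        SELECT COUNT(*) FROM orders o
        LEFT JOIN users u ON u.id = o.user_id
        WHERE o.user_id IS NOT NULL AND u.id IS NULL""",
    "negative_quantity": "SELECT COUNT(*) FROM orders WHERE quantity < 0",
    "completed_without_timestamp": """
        SELECT COUNT(*) FROM orders
        WHERE status = 'completed' AND completed_at IS NULL""",
}


def run_checks(conn):
    """Return the violation count for each check."""
    return {name: conn.execute(sql).fetchone()[0] for name, sql in CHECKS.items()}


conn = sqlite3.connect(":memory:")
conn.executescript("""
    CREATE TABLE users (id INTEGER);
    CREATE TABLE orders (user_id INTEGER, quantity INTEGER, status TEXT, completed_at TEXT);
    INSERT INTO users VALUES (1), (2);
    INSERT INTO orders VALUES
        (1, 2, 'completed', '2024-01-15'),
        (3, 1, 'pending', NULL),
        (2, -1, 'completed', NULL),
        (NULL, 4, 'pending', NULL);
""")
results = run_checks(conn)
```

The `IS NOT NULL` filter keeps null foreign keys out of the orphan count, since those belong under completeness.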

### Accuracy Indicators

Red flags that suggest accuracy issues:
- **Placeholder values**: 0, -1, 999999, "N/A", "TBD", "test", "xxx"
- **Default values**: Suspiciously high frequency of a single value
- **Stale data**: `updated_at` shows no recent changes in an active system
- **Impossible values**: Ages > 150, dates in the far future, negative durations
- **Round number bias**: All values ending in 0 or 5 (suggests estimation, not measurement)
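
Default values and round number bias can be measured as simple shares. A sketch with hypothetical helper names, assuming integer values for the round number check:

```python
from collections import Counter


def dominant_value(values):
    """Return the most frequent non-null value and its share of non-null rows."""
    data = [v for v in values if v is not None]  # assumes at least one value
    value, count = Counter(data).most_common(1)[0]
    return value, count / len(data)


def round_number_share(values):
    """Share of non-null integers whose last digit is 0 or 5."""
    data = [v for v in values if v is not None]  # assumes integer values
    return sum(v % 5 == 0 for v in data) / len(data)
```

If last digits were evenly spread, about 20% of values (2 of 10 digits) would end in 0 or 5, so a share far above that is the signal to investigate.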

### Timeliness Assessment

- When was the table last updated?
- What is the expected update frequency?
- Is there a lag between event time and load time?
- Are there gaps in the time series?
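
Lag and staleness could be checked like this, assuming each row carries both an event time and a load time in the same time zone (`timeliness` is a hypothetical name):

```python
import statistics
from datetime import datetime, timedelta


def timeliness(rows, now, expected_interval):
    """rows: (event_time, load_time) pairs; assumed non-empty, same time zone."""
    lags = [(loaded - event).total_seconds() for event, loaded in rows]
    last_load = max(loaded for _, loaded in rows)
    return {
        "last_load": last_load,
        "median_lag_seconds": statistics.median(lags),
        "max_lag_seconds": max(lags),
        # Stale if nothing has loaded within the expected update interval.
        "stale": now - last_load > expected_interval,
    }


# Usage with made-up timestamps and an assumed daily update frequency.
start = datetime(2024, 1, 15, 12, 0)
rows = [(start, start + timedelta(seconds=s)) for s in (60, 120, 600)]
report = timeliness(rows, now=datetime(2024, 1, 17), expected_interval=timedelta(days=1))
```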

## Pattern Discovery Techniques

### Distribution Analysis

For numeric columns, characterize the distribution:
- **Normal**: Bell-shaped, with mean and median close together
- **Skewed right**: Long tail of high values, mean usually above median (common for revenue, session duration)
- **Skewed left**: Long tail of low values, mean usually below median (less common)
- **Bimodal**: Two peaks (suggests two distinct populations)
- **Power law**: Few very large values, many small ones (common for user activity)
- **Uniform**: Roughly equal frequency across range (often synthetic or random)
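
Skew direction can be estimated with the moment coefficient of skewness (third central moment divided by the second raised to the power 1.5). A sketch in which the 0.5 cutoff is an assumed rule of thumb:

```python
import statistics


def skewness(data):
    """Moment coefficient of skewness; assumes non-constant numeric data."""
    mean = statistics.fmean(data)
    m2 = statistics.fmean([(x - mean) ** 2 for x in data])
    m3 = statistics.fmean([(x - mean) ** 3 for x in data])
    return m3 / m2 ** 1.5


def skew_label(data, cutoff=0.5):  # assumption: 0.5 is a rule-of-thumb cutoff
    g = skewness(data)
    if g > cutoff:
        return "skewed right"
    return "skewed left" if g < -cutoff else "roughly symmetric"
```

Skewness alone cannot separate normal, uniform, and symmetric bimodal data, since all three score near zero; a histogram tells them apart.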

### Temporal Patterns

For time series data, look for:
- **Trend**: Sustained upward or downward movement
- **Seasonality**: Repeating patterns (weekly, monthly, quarterly, annual)
- **Day-of-week effects**: Weekday vs. weekend differences
- **Holiday effects**: Drops or spikes around known holidays
- **Change points**: Sudden shifts in level or trend
- **Anomalies**: Individual data points that break the pattern
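
Two of these patterns have quick first-pass checks: group by weekday for day-of-week effects, and use a modified z-score based on the median absolute deviation (MAD) for anomalies. A sketch; the choice of method, the 3.5 threshold, and the helper names are assumptions:

```python
import statistics
from collections import defaultdict


def weekday_means(series):
    """series: (date, value) pairs. Keys are 0 (Monday) to 6 (Sunday)."""
    groups = defaultdict(list)
    for day, value in series:
        groups[day.weekday()].append(value)
    return {wd: statistics.fmean(vals) for wd, vals in sorted(groups.items())}


def anomaly_indexes(values, threshold=3.5):  # assumed threshold
    """Positions whose modified z-score exceeds the threshold."""
    med = statistics.median(values)
    mad = statistics.median(abs(v - med) for v in values)
    if mad == 0:
        return []  # the score is undefined when the MAD is zero
    # 0.6745 scales the MAD to be comparable to a standard deviation for normal data.
    return [i for i, v in enumerate(values) if 0.6745 * abs(v - med) / mad > threshold]
```

Remove trend and seasonality first; otherwise normal weekend dips or recent growth may be flagged as anomalies.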

### Segmentation Discovery

Identify natural segments by:
- Finding categorical columns with 3-20 distinct values
- Comparing metric distributions across segment values
- Looking for segments with significantly different behavior
- Testing whether segments are homogeneous or contain sub-segments
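
The first two steps above can be sketched as follows, assuming rows are dicts and using the median so skewed metrics do not distort the comparison (helper names are hypothetical):

```python
import statistics
from collections import defaultdict


def segment_candidates(rows, columns, low=3, high=20):
    """Columns whose distinct non-null count is within the 3-20 range."""
    def distinct(col):
        return len({r[col] for r in rows if r[col] is not None})
    return [c for c in columns if low <= distinct(c) <= high]


def compare_segments(rows, dimension, metric):
    """Count and median of the metric for each segment value."""
    groups = defaultdict(list)
    for r in rows:
        if r[metric] is not None:
            groups[r[dimension]].append(r[metric])
    # Assumption: the median is a better summary than the mean for skewed metrics.
    return {seg: (len(v), statistics.median(v)) for seg, v in groups.items()}
```

Check the counts before reading much into a difference; small segments produce noisy medians.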

### Correlation Exploration

Between numeric columns:
- Compute a correlation matrix for all metric pairs
- Flag strong correlations (|r| > 0.7) for investigation
- State explicitly that correlation does not imply causation
- Check for non-linear relationships (e.g., quadratic, logarithmic), which a linear correlation coefficient can understate or miss
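
A minimal sketch of the pairwise scan, assuming r means the Pearson coefficient and that rows with nulls have already been dropped (helper names are hypothetical):

```python
from itertools import combinations
from math import sqrt
from statistics import fmean


def pearson(xs, ys):
    """Pearson r, or None if either column is constant."""
    mx, my = fmean(xs), fmean(ys)
    sxy = sum((x - mx) * (y - my) for x, y in zip(xs, ys))
    sxx = sum((x - mx) ** 2 for x in xs)
    syy = sum((y - my) ** 2 for y in ys)
    if sxx == 0 or syy == 0:
        return None
    return sxy / sqrt(sxx * syy)


def strong_pairs(columns, threshold=0.7):
    """columns: name -> equal-length values, assumed free of nulls."""
    found = []
    for a, b in combinations(columns, 2):
        r = pearson(columns[a], columns[b])
        if r is not None and abs(r) > threshold:
            found.append((a, b, r))
    return found
```

For example, x = -2, -1, 0, 1, 2 and y = x squared give r = 0 even though y is fully determined by x.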

## Schema Understanding and Documentation

### Schema Documentation Template

When documenting a dataset for team use:

```markdown
## Table: [schema.table_name]

**Description**: [What this table represents]
**Grain**: [One row per...]
**Primary Key**: [column(s)]
**Row Count**: [approximate, with date]
**Update Frequency**: [real-time / hourly / daily / weekly]
**Owner**: [team or person responsible]

### Key Columns

| Column | Type | Description | Example Values | Notes |
|--------|------|-------------|----------------|-------|
| user_id | STRING | Unique user identifier | "usr_abc123" | FK to users.id |
| event_type | STRING | Type of event | "click", "view", "purchase" | 15 distinct values |
| revenue | DECIMAL | Transaction revenue in USD | 29.99, 149.00 | Null for non-purchase events |
| created_at | TIMESTAMP | When the event occurred | 2024-01-15 14:23:01 | Partitioned on this column |

### Relationships
- Joins to `users` on `user_id`
- Joins to `products` on `product_id`
- Parent of `event_details` (1:many on event_id)

### Known Issues
- [List any known data quality issues]
- [Note any gotchas for analysts]

### Common Query Patterns
- [Typical use cases for this table]
```

### Schema Exploration Queries

When connected to a data warehouse, use these patterns to discover schema:

```sql
-- List all tables in a schema (PostgreSQL)
SELECT table_name, table_type
FROM information_schema.tables
WHERE table_schema = 'public'
ORDER BY table_name;

-- Column details (PostgreSQL)
SELECT column_name, data_type, is_nullable, column_default
FROM information_schema.columns
WHERE table_name = 'my_table'
ORDER BY ordinal_position;

-- Table sizes (PostgreSQL)
SELECT relname, pg_size_pretty(pg_total_relation_size(relid))
FROM pg_catalog.pg_statio_user_tables
ORDER BY pg_total_relation_size(relid) DESC;

-- Row counts for all tables (general pattern)
-- Run per-table: SELECT COUNT(*) FROM table_name
```

### Lineage and Dependencies

When exploring an unfamiliar data environment:

1. Start with the "output" tables (what reports or dashboards consume)
2. Trace upstream to find the tables that feed into them
3. Identify raw/staging/mart layers
4. Map the transformation chain from raw data to analytical tables
5. Note where data is enriched, filtered, or aggregated
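
The upstream trace amounts to a breadth-first walk over table dependencies. A sketch assuming you have recorded each table's direct inputs in a dict; the table names are made up:

```python
from collections import deque


def trace_upstream(inputs, table):
    """Map each upstream table to its shortest distance from `table`."""
    depth = {table: 0}
    queue = deque([table])
    while queue:
        current = queue.popleft()
        for parent in inputs.get(current, []):
            if parent not in depth:  # also guards against cycles
                depth[parent] = depth[current] + 1
                queue.append(parent)
    del depth[table]
    return depth


# Hypothetical lineage: table -> tables it reads from.
inputs = {
    "mart_revenue": ["stg_orders", "stg_users"],
    "stg_orders": ["raw_orders"],
    "stg_users": ["raw_users"],
}
upstream = trace_upstream(inputs, "mart_revenue")
```

Tables with no recorded inputs are likely the raw layer.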

## Tips

- For very large tables (100M+ rows), profiling queries use sampling by default -- ask for exact counts if you need them
- When you explore a dataset for the first time, run this command to get the lay of the land before writing specific queries
- The quality flags are heuristic -- not every flag is a real problem, but each is worth a quick look
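
To judge whether a sampled rate (such as a null rate) is precise enough, a rough 95% interval can help. This sketch assumes a simple random sample of rows and uses the normal approximation, which is unreliable for rates very close to 0 or 1:

```python
from math import sqrt


def sampled_rate_interval(hits, sample_size, z=1.96):
    """Approximate 95% interval for a rate measured on a sample (hypothetical helper)."""
    p = hits / sample_size
    # Assumption: rows were sampled independently and uniformly at random.
    margin = z * sqrt(p * (1 - p) / sample_size)
    return max(0.0, p - margin), min(1.0, p + margin)
```

If the interval straddles a flag threshold such as 5% nulls, run the exact count. Distinct counts, minimums, maximums, and duplicate checks do not scale up from a sample this way.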
