---
name: sql-queries
description: Write correct, performant SQL across all major data warehouse dialects (Snowflake, BigQuery, Databricks, PostgreSQL, etc.). Use when writing queries, optimizing slow SQL, translating between dialects, or building complex analytical queries with CTEs, window functions, or aggregations.
user-invocable: false
---

# SQL Queries Skill

Write correct, performant, readable SQL across all major data warehouse dialects.

## Dialect-Specific Reference

### PostgreSQL (including Aurora, RDS, Supabase, Neon)

**Date/time:**
```sql
-- Current date/time
CURRENT_DATE, CURRENT_TIMESTAMP, NOW()

-- Date arithmetic
date_column + INTERVAL '7 days'
date_column - INTERVAL '1 month'

-- Truncate to period
DATE_TRUNC('month', created_at)

-- Extract parts
EXTRACT(YEAR FROM created_at)
EXTRACT(DOW FROM created_at)  -- 0=Sunday

-- Format
TO_CHAR(created_at, 'YYYY-MM-DD')
```

**String functions:**
```sql
-- Concatenation
first_name || ' ' || last_name  -- NULL if any operand is NULL
CONCAT(first_name, ' ', last_name)  -- ignores NULL arguments

-- Pattern matching
column ILIKE '%pattern%'  -- case-insensitive
column ~ '^regex_pattern$'  -- regex

-- String manipulation
LEFT(str, n), RIGHT(str, n)
SPLIT_PART(str, delimiter, position)
REGEXP_REPLACE(str, pattern, replacement)  -- first match only; pass 'g' as a fourth argument for all matches
```

**Arrays and JSON:**
```sql
-- JSON access
data->>'key'  -- text
data->'nested'->'key'  -- json
data#>>'{path,to,key}'  -- nested text

-- Array operations
ARRAY_AGG(column)
value = ANY(array_column)
array_column @> ARRAY['value']
```
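
A minimal sketch of how these operators combine in one query. The `orders` rows and their columns are hypothetical, inlined so the query runs without any tables.

```sql
-- Hypothetical sample data
WITH orders (id, data, tags) AS (
    VALUES
        (1, '{"customer": {"name": "Ada"}, "status": "paid"}'::jsonb, ARRAY['gift', 'rush']),
        (2, '{"customer": {"name": "Lin"}, "status": "open"}'::jsonb, ARRAY['rush'])
)
SELECT
    id,
    data->>'status' as status,                 -- top-level key as text
    data#>>'{customer,name}' as customer_name  -- nested key as text
FROM orders
WHERE 'rush' = ANY(tags)       -- tags contains this single element
  AND tags @> ARRAY['gift'];   -- tags contains every element of the right-hand array
-- Returns one row: 1, paid, Ada
```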

**Performance tips:**
- Use `EXPLAIN ANALYZE` to profile queries
- Create indexes on frequently filtered/joined columns
- Use `EXISTS` over `IN` for correlated subqueries
- Partial indexes for common filter conditions
- Use connection pooling for concurrent access
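
One way to apply the indexing and profiling tips together, assuming a hypothetical `users`/`orders` schema in which `status = 'open'` is the common filter:

```sql
-- Hypothetical schema
CREATE TABLE users (user_id bigint PRIMARY KEY);
CREATE TABLE orders (
    order_id bigint PRIMARY KEY,
    user_id  bigint NOT NULL,
    status   text NOT NULL
);

-- Partial index: stores entries only for open orders
CREATE INDEX orders_open_user_idx ON orders (user_id) WHERE status = 'open';

-- Profile a correlated EXISTS whose filter matches the index predicate
EXPLAIN ANALYZE
SELECT u.user_id
FROM users u
WHERE EXISTS (
    SELECT 1
    FROM orders o
    WHERE o.user_id = u.user_id
      AND o.status = 'open'
);
```

The planner can use a partial index only when the query's filter implies the index predicate, and it may still pick a sequential scan on small tables.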

---

### Snowflake

**Date/time:**
```sql
-- Current date/time
CURRENT_DATE(), CURRENT_TIMESTAMP(), SYSDATE()

-- Date arithmetic
DATEADD(day, 7, date_column)
DATEDIFF(day, start_date, end_date)

-- Truncate to period
DATE_TRUNC('month', created_at)

-- Extract parts
YEAR(created_at), MONTH(created_at), DAY(created_at)
DAYOFWEEK(created_at)  -- 0=Sunday under the default WEEK_START setting

-- Format
TO_CHAR(created_at, 'YYYY-MM-DD')
```

**String functions:**
```sql
-- Case-insensitive by default (depends on collation)
column ILIKE '%pattern%'
REGEXP_LIKE(column, 'pattern')

-- Parse JSON
column:key::string  -- dot notation for VARIANT
PARSE_JSON('{"key": "value"}')
GET_PATH(variant_col, 'path.to.key')

-- Flatten arrays/objects
SELECT f.value FROM table, LATERAL FLATTEN(input => array_col) f
```

**Semi-structured data:**
```sql
-- VARIANT type access
data:customer:name::STRING
data:items[0]:price::NUMBER

-- Flatten nested structures
SELECT
    t.id,
    item.value:name::STRING as item_name,
    item.value:qty::NUMBER as quantity
FROM my_table t,
LATERAL FLATTEN(input => t.data:items) item
```

**Performance tips:**
- Use clustering keys on large tables (not traditional indexes)
- Filter on clustering key columns to enable micro-partition pruning
- Size the warehouse to match query complexity
- Query `TABLE(RESULT_SCAN(LAST_QUERY_ID()))` to reuse the previous result instead of re-running an expensive query
- Use transient tables for staging/temp data (no Fail-safe period, so lower storage cost)
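
A rough sketch of these tips in sequence. The `events` and `daily_revenue_staging` tables and their columns are hypothetical, and the statements are assumed to run in one session so that `LAST_QUERY_ID()` refers to the aggregation.

```sql
-- Hypothetical large table, clustered on the column most queries filter by
CREATE TABLE events (
    event_date DATE,
    user_id    NUMBER,
    revenue    NUMBER(12, 2)
) CLUSTER BY (event_date);

-- Filtering on the clustering key lets Snowflake skip micro-partitions
SELECT event_date, SUM(revenue) as daily_revenue
FROM events
WHERE event_date >= DATEADD(day, -30, CURRENT_DATE())
GROUP BY event_date;

-- Stage the previous result without recomputing it (hypothetical table name)
CREATE TRANSIENT TABLE daily_revenue_staging AS
SELECT event_date, daily_revenue
FROM TABLE(RESULT_SCAN(LAST_QUERY_ID()));
```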

---

### BigQuery (Google Cloud)

**Date/time:**
```sql
-- Current date/time
CURRENT_DATE(), CURRENT_TIMESTAMP()

-- Date arithmetic
DATE_ADD(date_column, INTERVAL 7 DAY)
DATE_SUB(date_column, INTERVAL 1 MONTH)
DATE_DIFF(end_date, start_date, DAY)
TIMESTAMP_DIFF(end_ts, start_ts, HOUR)

-- Truncate to period
DATE_TRUNC(created_at, MONTH)
TIMESTAMP_TRUNC(created_at, HOUR)

-- Extract parts
EXTRACT(YEAR FROM created_at)
EXTRACT(DAYOFWEEK FROM created_at)  -- 1=Sunday

-- Format
FORMAT_DATE('%Y-%m-%d', date_column)
FORMAT_TIMESTAMP('%Y-%m-%d %H:%M:%S', ts_column)
```

**String functions:**
```sql
-- No ILIKE: use LOWER() with a lowercase pattern
LOWER(column) LIKE '%pattern%'
REGEXP_CONTAINS(column, r'pattern')
REGEXP_EXTRACT(column, r'pattern')

-- String manipulation
SPLIT(str, delimiter)  -- returns ARRAY
ARRAY_TO_STRING(array, delimiter)
```

**Arrays and structs:**
```sql
-- Array operations
ARRAY_AGG(column)
UNNEST(array_column)
ARRAY_LENGTH(array_column)
value IN UNNEST(array_column)

-- Struct access
struct_column.field_name
```
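
`UNNEST` usually appears in the `FROM` clause, where it turns array elements into rows. A minimal sketch, using hypothetical inline `orders` data with an array of structs:

```sql
-- Hypothetical sample data
WITH orders AS (
    SELECT 1 as id, [STRUCT('pen' as name, 2 as qty), STRUCT('ink' as name, 1 as qty)] as items
    UNION ALL
    SELECT 2, [STRUCT('pad' as name, 5 as qty)]
)
SELECT
    o.id,
    item.name as item_name,  -- struct field access on each element
    item.qty as quantity
FROM orders o
CROSS JOIN UNNEST(o.items) as item;  -- one output row per array element
```

`CROSS JOIN UNNEST` drops rows whose array is empty or NULL; use `LEFT JOIN UNNEST` to keep them.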

**Performance tips:**
- Always filter on partition columns (usually date) to reduce bytes scanned
- Use clustering for frequently filtered columns within partitions
- Use `APPROX_COUNT_DISTINCT()` for large-scale cardinality estimates
- Avoid `SELECT *`: on-demand pricing bills by bytes scanned
- Use `DECLARE` and `SET` for parameterized scripts
- Preview query cost with a dry run before executing large queries
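
These tips can be sketched as a short script, assuming an existing dataset named `analytics` and a hypothetical `events` table:

```sql
-- Variables must be declared at the start of the script
DECLARE start_date DATE;
SET start_date = DATE_SUB(CURRENT_DATE(), INTERVAL 7 DAY);

-- Hypothetical dataset, table, and columns
CREATE TABLE IF NOT EXISTS analytics.events (
    event_date DATE,
    country    STRING,
    user_id    STRING
)
PARTITION BY event_date
CLUSTER BY country
OPTIONS (require_partition_filter = TRUE);  -- reject queries that omit a partition filter

SELECT
    event_date,
    APPROX_COUNT_DISTINCT(user_id) as approx_users  -- estimate, not an exact count
FROM analytics.events
WHERE event_date >= start_date  -- partition filter
  AND country = 'US'            -- clustering column filter
GROUP BY event_date;
```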

---

### Redshift (Amazon)

**Date/time:**
```sql
-- Current date/time
CURRENT_DATE, GETDATE(), SYSDATE

-- Date arithmetic
DATEADD(day, 7, date_column)
DATEDIFF(day, start_date, end_date)

-- Truncate to period
DATE_TRUNC('month', created_at)

-- Extract parts
EXTRACT(YEAR FROM created_at)
DATE_PART('dow', created_at)  -- 0=Sunday
```

**String functions:**
```sql
-- Case-insensitive
column ILIKE '%pattern%'
REGEXP_INSTR(column, 'pattern') > 0

-- String manipulation
SPLIT_PART(str, delimiter, position)
LISTAGG(column, ', ') WITHIN GROUP (ORDER BY column)
```

**Performance tips:**
- Design distribution keys for collocated joins (DISTKEY)
- Use sort keys for frequently filtered columns (SORTKEY)
- Use `EXPLAIN` to check query plan
- Avoid cross-node data movement (watch for DS_BCAST and DS_DIST)
- `ANALYZE` and `VACUUM` regularly
- Use late-binding views for schema flexibility
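
A minimal sketch of a collocated join and a late-binding view. The tables, columns, and view name are hypothetical, and everything is assumed to live in the `public` schema.

```sql
-- Hypothetical tables, both distributed on the join column
CREATE TABLE public.customers (
    customer_id BIGINT,
    country     VARCHAR(32)
) DISTSTYLE KEY DISTKEY (customer_id);

CREATE TABLE public.orders (
    order_id    BIGINT,
    customer_id BIGINT,
    order_date  DATE,
    amount      DECIMAL(12, 2)
) DISTSTYLE KEY DISTKEY (customer_id) SORTKEY (order_date);

-- Check the join step of the plan; matching DISTKEYs aim for DS_DIST_NONE
EXPLAIN
SELECT c.country, SUM(o.amount) as total_amount
FROM public.orders o
JOIN public.customers c ON o.customer_id = c.customer_id
WHERE o.order_date >= '2024-01-01'  -- range filter on the sort key
GROUP BY c.country;

-- Late-binding views require schema-qualified table names
CREATE VIEW public.orders_v AS
SELECT order_id, customer_id, amount
FROM public.orders
WITH NO SCHEMA BINDING;
```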

---

### Databricks SQL

**Date/time:**
```sql
-- Current date/time
CURRENT_DATE(), CURRENT_TIMESTAMP()

-- Date arithmetic
DATE_ADD(date_column, 7)
DATEDIFF(end_date, start_date)
ADD_MONTHS(date_column, 1)

-- Truncate to period
DATE_TRUNC('MONTH', created_at)
TRUNC(date_column, 'MM')

-- Extract parts
YEAR(created_at), MONTH(created_at)
DAYOFWEEK(created_at)  -- 1=Sunday
```

**Delta Lake features:**
```sql
-- Time travel
SELECT * FROM my_table TIMESTAMP AS OF '2024-01-15'
SELECT * FROM my_table VERSION AS OF 42

-- Describe history
DESCRIBE HISTORY my_table

-- Merge (upsert)
MERGE INTO target USING source
ON target.id = source.id
WHEN MATCHED THEN UPDATE SET *
WHEN NOT MATCHED THEN INSERT *
```

**Performance tips:**
- Use Delta Lake's `OPTIMIZE` and `ZORDER` for query performance
- Leverage Photon engine for compute-intensive queries
- Use `CACHE TABLE` for frequently accessed datasets
- Partition by low-cardinality date columns
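
One possible layout, assuming a hypothetical `events` table that is large enough to partition by date and is often filtered by `user_id`:

```sql
-- Hypothetical Delta table partitioned by a low-cardinality date column
CREATE TABLE events (
    event_date DATE,
    user_id    BIGINT,
    event      STRING
)
USING DELTA
PARTITIONED BY (event_date);

-- Compact the selected partitions and colocate rows by user_id.
-- The WHERE clause may reference partition columns only.
OPTIMIZE events
WHERE event_date >= '2024-01-01'
ZORDER BY (user_id);

-- Prunes by partition, then can skip files using user_id statistics
SELECT event_date, event
FROM events
WHERE event_date >= '2024-01-01'
  AND user_id = 42;
```

Z-ordering suits high-cardinality filter columns and cannot be applied to a partition column.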

---

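## Common SQL Patterns

These patterns use PostgreSQL date syntax; substitute the equivalent date functions when targeting another dialect.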

### Window Functions

```sql
-- Ranking
ROW_NUMBER() OVER (PARTITION BY user_id ORDER BY created_at DESC)
RANK() OVER (PARTITION BY category ORDER BY revenue DESC)
DENSE_RANK() OVER (ORDER BY score DESC)

-- Running totals / moving averages
SUM(revenue) OVER (ORDER BY date_col ROWS BETWEEN UNBOUNDED PRECEDING AND CURRENT ROW) as running_total
AVG(revenue) OVER (ORDER BY date_col ROWS BETWEEN 6 PRECEDING AND CURRENT ROW) as moving_avg_7d  -- 7 rows; equals 7 days only with one row per day

-- Lag / Lead
LAG(value, 1) OVER (PARTITION BY entity ORDER BY date_col) as prev_value
LEAD(value, 1) OVER (PARTITION BY entity ORDER BY date_col) as next_value

-- First / Last value (LAST_VALUE needs the explicit frame; the default frame usually ends at the current row)
FIRST_VALUE(status) OVER (PARTITION BY user_id ORDER BY created_at ROWS BETWEEN UNBOUNDED PRECEDING AND UNBOUNDED FOLLOWING)
LAST_VALUE(status) OVER (PARTITION BY user_id ORDER BY created_at ROWS BETWEEN UNBOUNDED PRECEDING AND UNBOUNDED FOLLOWING)

-- Percent of total
revenue / SUM(revenue) OVER () as pct_of_total
revenue / SUM(revenue) OVER (PARTITION BY category) as pct_of_category
```
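
A `ROWS` frame counts rows, not days, so gaps in the dates change what a moving average covers. A small sketch of the difference, assuming PostgreSQL 11 or later (for `RANGE` with an interval offset) and hypothetical inline data:

```sql
-- Hypothetical daily revenue with a gap between Jan 2 and Jan 10
WITH daily (date_col, revenue) AS (
    VALUES
        (DATE '2024-01-01', 10),
        (DATE '2024-01-02', 20),
        (DATE '2024-01-10', 60)
)
SELECT
    date_col,
    -- Current row plus up to six preceding rows, however old
    AVG(revenue) OVER (
        ORDER BY date_col
        ROWS BETWEEN 6 PRECEDING AND CURRENT ROW
    ) as avg_last_7_rows,
    -- Only rows dated within the last seven calendar days
    AVG(revenue) OVER (
        ORDER BY date_col
        RANGE BETWEEN INTERVAL '6 days' PRECEDING AND CURRENT ROW
    ) as avg_last_7_days
FROM daily
ORDER BY date_col;
-- For 2024-01-10: avg_last_7_rows is 30, avg_last_7_days is 60
```

Neither frame treats missing days as zero; join to a calendar table first if empty days should lower the average.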

### CTEs for Readability

```sql
WITH
-- Step 1: Define the base population
base_users AS (
    SELECT user_id, created_at, plan_type
    FROM users
    WHERE created_at >= DATE '2024-01-01'
      AND status = 'active'
),

-- Step 2: Calculate user-level metrics
user_metrics AS (
    SELECT
        u.user_id,
        u.plan_type,
        COUNT(DISTINCT e.session_id) as session_count,
        SUM(e.revenue) as total_revenue
    FROM base_users u
    LEFT JOIN events e ON u.user_id = e.user_id
    GROUP BY u.user_id, u.plan_type
),

-- Step 3: Aggregate to summary level
summary AS (
    SELECT
        plan_type,
        COUNT(*) as user_count,
        AVG(session_count) as avg_sessions,
        SUM(total_revenue) as total_revenue
    FROM user_metrics
    GROUP BY plan_type
)

SELECT * FROM summary ORDER BY total_revenue DESC;
```

### Cohort Retention

```sql
WITH cohorts AS (
    SELECT
        user_id,
        DATE_TRUNC('month', first_activity_date) as cohort_month
    FROM users
),
activity AS (
    SELECT
        user_id,
        DATE_TRUNC('month', activity_date) as activity_month
    FROM user_activity
)
SELECT
    c.cohort_month,
    COUNT(DISTINCT c.user_id) as cohort_size,
    COUNT(DISTINCT CASE
        WHEN a.activity_month = c.cohort_month THEN a.user_id
    END) as month_0,
    COUNT(DISTINCT CASE
        WHEN a.activity_month = c.cohort_month + INTERVAL '1 month' THEN a.user_id
    END) as month_1,
    COUNT(DISTINCT CASE
        WHEN a.activity_month = c.cohort_month + INTERVAL '3 months' THEN a.user_id
    END) as month_3
FROM cohorts c
LEFT JOIN activity a ON c.user_id = a.user_id
GROUP BY c.cohort_month
ORDER BY c.cohort_month;
```

### Funnel Analysis

```sql
-- Each step is counted independently: step order is not enforced, so a rate can exceed 100%
WITH funnel AS (
    SELECT
        user_id,
        MAX(CASE WHEN event = 'page_view' THEN 1 ELSE 0 END) as step_1_view,
        MAX(CASE WHEN event = 'signup_start' THEN 1 ELSE 0 END) as step_2_start,
        MAX(CASE WHEN event = 'signup_complete' THEN 1 ELSE 0 END) as step_3_complete,
        MAX(CASE WHEN event = 'first_purchase' THEN 1 ELSE 0 END) as step_4_purchase
    FROM events
    WHERE event_date >= CURRENT_DATE - INTERVAL '30 days'
    GROUP BY user_id
)
SELECT
    COUNT(*) as total_users,
    SUM(step_1_view) as viewed,
    SUM(step_2_start) as started_signup,
    SUM(step_3_complete) as completed_signup,
    SUM(step_4_purchase) as purchased,
    ROUND(100.0 * SUM(step_2_start) / NULLIF(SUM(step_1_view), 0), 1) as view_to_start_pct,
    ROUND(100.0 * SUM(step_3_complete) / NULLIF(SUM(step_2_start), 0), 1) as start_to_complete_pct,
    ROUND(100.0 * SUM(step_4_purchase) / NULLIF(SUM(step_3_complete), 0), 1) as complete_to_purchase_pct
FROM funnel;
```
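
To count a step only when the earlier steps happened first, one option is to compare each user's first timestamp per step. This sketch covers the first three steps and assumes a hypothetical `event_time` column and inline sample rows.

```sql
-- Hypothetical sample data: user 2 starts signup before any page view
WITH events (user_id, event, event_time) AS (
    VALUES
        (1, 'page_view',       TIMESTAMP '2024-01-01 09:00'),
        (1, 'signup_start',    TIMESTAMP '2024-01-01 09:05'),
        (1, 'signup_complete', TIMESTAMP '2024-01-01 09:10'),
        (2, 'signup_start',    TIMESTAMP '2024-01-01 10:00'),
        (2, 'page_view',       TIMESTAMP '2024-01-01 10:05')
),
first_seen AS (
    -- First occurrence of each step per user (NULL if it never happened)
    SELECT
        user_id,
        MIN(CASE WHEN event = 'page_view' THEN event_time END) as viewed_at,
        MIN(CASE WHEN event = 'signup_start' THEN event_time END) as started_at,
        MIN(CASE WHEN event = 'signup_complete' THEN event_time END) as completed_at
    FROM events
    GROUP BY user_id
)
SELECT
    COUNT(viewed_at) as viewed,
    COUNT(CASE WHEN started_at >= viewed_at THEN 1 END) as started_signup,
    COUNT(CASE WHEN started_at >= viewed_at
                AND completed_at >= started_at THEN 1 END) as completed_signup
FROM first_seen;
-- Returns 2, 1, 1
```

Because only first occurrences are compared, a user whose first pass was out of order is excluded even if a later pass was in order.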

### Deduplication

```sql
-- Keep the most recent record per key
-- (ties on updated_at are broken arbitrarily; the output includes the rn helper column)
WITH ranked AS (
    SELECT
        *,
        ROW_NUMBER() OVER (
            PARTITION BY entity_id
            ORDER BY updated_at DESC
        ) as rn
    FROM source_table
)
SELECT * FROM ranked WHERE rn = 1;
```
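
Most dialects offer a shorter form that needs no helper column. A sketch of two alternatives, assuming `updated_at` is never NULL and adding a hypothetical unique `record_id` column so that ties resolve deterministically:

```sql
-- Snowflake, BigQuery, Databricks, Redshift: filter directly on the window function
SELECT *
FROM source_table s
QUALIFY ROW_NUMBER() OVER (
    PARTITION BY s.entity_id
    ORDER BY s.updated_at DESC, s.record_id DESC  -- record_id is a hypothetical tie-breaker
) = 1;

-- PostgreSQL (no QUALIFY): keep the first row per entity_id in the sort order
SELECT DISTINCT ON (entity_id) *
FROM source_table
ORDER BY entity_id, updated_at DESC, record_id DESC;
```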

## Error Handling and Debugging

When a query fails:

1. **Syntax errors**: Check for dialect-specific syntax (e.g., `ILIKE` not available in BigQuery, `SAFE_DIVIDE` only in BigQuery)
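2. **Column not found**: Verify column names against the schema, checking for typos and case mismatches (PostgreSQL folds unquoted identifiers to lowercase and treats quoted ones as case-sensitive)
3. **Type mismatches**: Cast explicitly when comparing different types (`CAST(col AS DATE)`, or `col::DATE` outside BigQuery)
4. **Division by zero**: Use `NULLIF(denominator, 0)` or dialect-specific safe division (`SAFE_DIVIDE` in BigQuery, `TRY_DIVIDE` in Databricks, `DIV0` in Snowflake, which returns 0 instead of NULL)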
5. **Ambiguous columns**: Always qualify column names with table alias in JOINs
6. **Group by errors**: All non-aggregated columns must be in GROUP BY (except in BigQuery which allows grouping by alias)
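
Items 3 through 6 can be sketched in one PostgreSQL query. The `users` and `visits` rows are hypothetical, with `visit_day` deliberately stored as text and one user having zero views.

```sql
-- Hypothetical sample data
WITH users (user_id, plan_type) AS (
    VALUES (1, 'pro'), (2, 'free')
),
visits (user_id, visit_day, clicks, views) AS (
    VALUES (1, '2024-01-05', 3, 10), (2, '2024-01-06', 0, 0)
)
SELECT
    u.plan_type,
    100.0 * SUM(v.clicks) / NULLIF(SUM(v.views), 0) as click_pct  -- NULL instead of an error
FROM users u
JOIN visits v ON u.user_id = v.user_id                -- user_id qualified on both sides
WHERE CAST(v.visit_day AS DATE) >= DATE '2024-01-01'  -- explicit text-to-date cast
GROUP BY u.plan_type;                                 -- the only non-aggregated column
-- click_pct is 30 for 'pro' and NULL for 'free'
```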
