---
name: statistical-analysis
description: Apply statistical methods including descriptive stats, trend analysis, outlier detection, and hypothesis testing. Use when analyzing distributions, testing for significance, detecting anomalies, computing correlations, or interpreting statistical results.
user-invocable: false
---

# Statistical Analysis Skill

Descriptive statistics, trend analysis, outlier detection, hypothesis testing, and guidance on when to be cautious about statistical claims.

## Descriptive Statistics Methodology

### Central Tendency

Choose the right measure of center based on the data:

| Situation | Use | Why |
|---|---|---|
| Symmetric distribution, no outliers | Mean | Uses every value; most efficient estimator for roughly normal data |
| Skewed distribution | Median | Robust to outliers |
| Categorical or ordinal data | Mode | Only option for non-numeric |
| Highly skewed with outliers (e.g., revenue per user) | Median + mean | Report both; the gap shows skew |

**Always report mean and median together for business metrics.** If they diverge substantially, the data is skewed or contains extreme values, and the mean alone is misleading.
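A minimal sketch of why both numbers matter, using the standard library and a hypothetical `revenue` list (the values are made up for illustration):

```python
from statistics import mean, median

# Hypothetical revenue per user: nine typical accounts and one very large one
revenue = [10, 12, 12, 15, 18, 20, 22, 25, 30, 836]

avg = mean(revenue)
mid = median(revenue)
ratio = avg / mid  # well above 1 suggests a long right tail

print(f"mean={avg:.1f}, median={mid:.1f}, ratio={ratio:.2f}")
# mean=100.0, median=19.0, ratio=5.26
```

Nine of the ten users spend 30 or less, so the mean of 100 describes none of them.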

### Spread and Variability

- **Standard deviation**: How far values typically fall from the mean. Use with normally distributed data.
- **Interquartile range (IQR)**: Distance from p25 to p75. Robust to outliers. Use with skewed data.
- **Coefficient of variation (CV)**: StdDev / Mean. Use to compare variability across metrics with different scales. Only meaningful for positive metrics whose mean is not near zero.
- **Range**: Max minus min. Sensitive to outliers but gives a quick sense of data extent.
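The four measures can be compared side by side. This sketch assumes a hypothetical `spread` helper and made-up data, and shows which measures react to a single extreme value:

```python
from statistics import mean, quantiles, stdev


def spread(values):
    """Hypothetical helper: return the four spread measures for a list of numbers."""
    # "inclusive" interpolates linearly between the observed values
    q1, _, q3 = quantiles(values, n=4, method="inclusive")
    sd = stdev(values)  # sample standard deviation
    return {
        "std": sd,
        "iqr": q3 - q1,
        "cv": sd / mean(values),
        "range": max(values) - min(values),
    }


typical = spread([10, 20, 30, 40, 50])
with_outlier = spread([10, 20, 30, 40, 500])  # same data, last value inflated

print(typical["iqr"], with_outlier["iqr"])      # 20.0 20.0
print(typical["range"], with_outlier["range"])  # 40 490
```

The IQR is unchanged, while the standard deviation, CV, and range all jump.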

### Percentiles for Business Context

Report key percentiles to tell a richer story than the mean alone:

```
p1:   Cutoff for the bottom 1% (floor / minimum typical value)
p5:   Low end of normal range
p25:  First quartile
p50:  Median (typical user)
p75:  Third quartile
p90:  Cutoff for the top 10% / power users
p95:  High end of normal range
p99:  Cutoff for the top 1% / extreme users
```

**Example narrative**: "The median session duration is 4.2 minutes, but the top 10% of users spend over 22 minutes per session, pulling the mean up to 7.8 minutes."
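One way to produce these percentiles and a narrative like the one above, assuming a synthetic, right-skewed `durations` list in minutes:

```python
from statistics import mean, quantiles

# Synthetic right-skewed session durations (minutes), for illustration only
durations = [i * i / 100 for i in range(101)]

# n=100 returns 99 cut points, so the p-th percentile is at index p - 1
cuts = quantiles(durations, n=100, method="inclusive")
pct = {p: cuts[p - 1] for p in (1, 5, 25, 50, 75, 90, 95, 99)}

print(f"Median is {pct[50]:.1f} min, the top 10% exceed {pct[90]:.1f} min, "
      f"and the mean is {mean(durations):.1f} min.")
# Median is 25.0 min, the top 10% exceed 81.0 min, and the mean is 33.5 min.
```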

### Describing Distributions

Characterize every numeric distribution you analyze:

- **Shape**: Normal, right-skewed, left-skewed, bimodal, uniform, heavy-tailed
- **Center**: Mean and median (and the gap between them)
- **Spread**: Standard deviation or IQR
- **Outliers**: How many and how extreme
- **Bounds**: Is there a natural floor (zero) or ceiling (100%)?
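This checklist can be sketched as a single profiling function. The `profile` helper and sample data are hypothetical; moment skewness stands in for "shape" and the 1.5 × IQR rule for "outliers":

```python
from statistics import mean, median, pstdev, quantiles


def profile(values):
    """Hypothetical helper: summarize shape, center, spread, outliers, and bounds."""
    m, sd = mean(values), pstdev(values)
    q1, _, q3 = quantiles(values, n=4, method="inclusive")
    iqr = q3 - q1
    low, high = q1 - 1.5 * iqr, q3 + 1.5 * iqr
    return {
        # Moment skewness: positive = right tail, negative = left tail
        "skew": mean([((x - m) / sd) ** 3 for x in values]),
        "mean": m,
        "median": median(values),
        "iqr": iqr,
        "n_outliers": sum(x < low or x > high for x in values),
        "min": min(values),  # compare with any natural floor
        "max": max(values),  # compare with any natural ceiling
    }


summary = profile([1, 2, 2, 3, 3, 3, 4, 4, 5, 23])  # made-up orders per customer
print(summary)
```

Skewness cannot reveal a bimodal shape, so a histogram is still worth plotting.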

## Trend Analysis and Forecasting

### Identifying Trends

**Moving averages** to smooth noise:
```python
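# Assumes df is a pandas DataFrame with one row per day, sorted by date.
# min_periods=1 means the earliest rows average fewer days and are noisier.

# 7-day moving average (good for daily data with weekly seasonality)
df['ma_7d'] = df['metric'].rolling(window=7, min_periods=1).mean()

# 28-day moving average (four full weeks; also dampens most monthly patterns)
df['ma_28d'] = df['metric'].rolling(window=28, min_periods=1).mean()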
```

**Period-over-period comparison**:
- Week-over-week (WoW): Compare to the same day last week
- Month-over-month (MoM): Compare to the previous month
- Year-over-year (YoY): Compare to the same period last year; the gold standard for seasonal businesses
- Same-day-last-year: Compare a specific calendar date (note that it falls on a different weekday)
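A minimal sketch of lag-based comparisons, assuming a hypothetical `daily` dict of date to metric value. The 364-day lag (52 weeks) is one common choice for a yearly comparison that lands on the same weekday:

```python
from datetime import date, timedelta


def change_vs(series, day, lag_days):
    """Hypothetical helper: relative change versus lag_days earlier."""
    prior = series.get(day - timedelta(days=lag_days))
    if not prior:  # missing or zero baseline: growth is undefined
        return None
    return series[day] / prior - 1


# Made-up values; all three dates are the same weekday
daily = {date(2023, 3, 17): 80, date(2024, 3, 8): 100, date(2024, 3, 15): 120}
today = date(2024, 3, 15)

wow = change_vs(daily, today, 7)
yoy = change_vs(daily, today, 364)
print(f"WoW {wow:+.0%}, YoY {yoy:+.0%}")  # WoW +20%, YoY +50%
```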

**Growth rates**:
```
Simple growth: (current - previous) / previous
CAGR: (ending / beginning) ^ (1 / years) - 1
Log growth: ln(current / previous)  -- symmetric and additive across periods, better for volatile series
```
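The three formulas translate directly to code. This sketch uses hypothetical function names and made-up values to show why log growth suits volatile series:

```python
from math import log


def simple_growth(current, previous):
    return (current - previous) / previous


def cagr(ending, beginning, years):
    return (ending / beginning) ** (1 / years) - 1


def log_growth(current, previous):
    return log(current / previous)  # requires positive values


# A round trip 100 -> 150 -> 100 has no net change
simple_sum = simple_growth(150, 100) + simple_growth(100, 150)  # +50% then -33.3%
log_sum = log_growth(150, 100) + log_growth(100, 150)           # cancels to ~0

print(f"{simple_sum:.3f}")         # 0.167
print(f"{cagr(121, 100, 2):.1%}")  # 10.0%
```

Adding simple growth rates suggests a gain that never happened, while log growth rates sum to the true net change.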

### Seasonality Detection

Check for periodic patterns:
1. Plot the raw time series and inspect it visually first
2. Compute day-of-week averages: is there a clear weekly pattern?
3. Compute month-of-year averages: is there an annual cycle?
4. When comparing periods, always use YoY or same-period comparisons to avoid conflating trend with seasonality
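Step 2 can be sketched as a day-of-week index (weekday average divided by overall average). The `daily` data is synthetic, with an assumed weekend dip:

```python
from collections import defaultdict
from datetime import date, timedelta
from statistics import mean

# Synthetic data: four full weeks, lower on weekends (assumption for illustration)
start = date(2024, 1, 1)  # a Monday
days = [start + timedelta(days=i) for i in range(28)]
daily = {d: 50 if d.weekday() >= 5 else 120 for d in days}

by_weekday = defaultdict(list)
for d, value in daily.items():
    by_weekday[d.weekday()].append(value)  # 0 = Monday, 6 = Sunday

overall = mean(daily.values())
index = {wd: mean(vals) / overall for wd, vals in sorted(by_weekday.items())}
print(index[0], index[5])  # 1.2 0.5
```

Indices far from 1.0 point to a weekly pattern. Grouping by `d.month` gives step 3, which needs at least two years of data to separate an annual cycle from a trend.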

### Forecasting (Simple Methods)

For business analysts (not data scientists), use straightforward methods:

- **Naive forecast**: Tomorrow = today. Use as a baseline.
- **Seasonal naive**: Tomorrow = same day last week/year.
- **Linear trend**: Fit a line to historical data. Only for clearly linear trends.
- **Moving average forecast**: Use the trailing average as the forecast.
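A minimal sketch of all four one-step-ahead forecasts, with hypothetical function names and a synthetic series that grows by 2 per day:

```python
from statistics import mean


def naive(history):
    return history[-1]


def seasonal_naive(history, period=7):
    return history[-period]  # same weekday last week, for daily data


def moving_average(history, window=7):
    return mean(history[-window:])


def linear_trend(history):
    # Ordinary least squares on the time index, extrapolated one step
    xs = list(range(len(history)))
    x_bar, y_bar = mean(xs), mean(history)
    slope = (sum((x - x_bar) * (y - y_bar) for x, y in zip(xs, history))
             / sum((x - x_bar) ** 2 for x in xs))
    return y_bar + slope * (len(history) - x_bar)


history = [100 + 2 * t for t in range(14)]  # synthetic: 100, 102, ..., 126
for method in (naive, seasonal_naive, moving_average, linear_trend):
    print(method.__name__, method(history))
```

The next value in this series would be 128. Only the linear trend reaches it; the other three lag behind a steadily rising series.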

**Always communicate uncertainty**. Provide a range, not a point estimate:
- "We expect 10K-12K signups next month based on the 3-month trend"
- NOT "We will get exactly 11,234 signups next month"
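One simple way to get a range is to backtest the method and apply its past errors to the new forecast. This sketch assumes made-up monthly `signups` and a 3-month trailing average; the result is a rough empirical range, not a formal prediction interval:

```python
from statistics import mean

signups = [9000, 9600, 9300, 10200, 9900, 10500, 10200, 11100]  # hypothetical
window = 3

# Backtest: actual minus what the trailing average would have predicted
errors = [signups[t] - mean(signups[t - window:t])
          for t in range(window, len(signups))]

point = mean(signups[-window:])
low, high = point + min(errors), point + max(errors)
print(f"{low:,.0f} to {high:,.0f}")  # 10,600 to 11,500
```

None of the past errors here are negative, which signals that the trailing average tends to under-forecast this growing series.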

**When to escalate to a data scientist**: Non-linear trends, multiple seasonalities, external factors (marketing spend, holidays), or when forecast accuracy matters for resource allocation.

## Outlier and Anomaly Detection

### Statistical Methods

**Z-score method** (for normally distributed data):
```python
z_scores = (df['value'] - df['value'].mean()) / df['value'].std()
outliers = df[abs(z_scores) > 3]  # More than 3 standard deviations
```

**IQR method** (robust to non-normal distributions):
```python
Q1 = df['value'].quantile(0.25)
Q3 = df['value'].quantile(0.75)
IQR = Q3 - Q1
lower_bound = Q1 - 1.5 * IQR
upper_bound = Q3 + 1.5 * IQR
outliers = df[(df['value'] < lower_bound) | (df['value'] > upper_bound)]
```

**Percentile method** (simplest, but flags roughly 2% of rows whether or not they are unusual):
```python
outliers = df[(df['value'] < df['value'].quantile(0.01)) |
              (df['value'] > df['value'].quantile(0.99))]
```
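The methods can disagree on the same data. A small sketch with made-up values, using the standard library instead of pandas:

```python
from statistics import mean, quantiles, stdev

values = [10, 11, 9, 10, 12, 10, 11, 9, 10, 100]  # hypothetical, one extreme value

# Z-score rule: 100 inflates the standard deviation it is measured against
m, sd = mean(values), stdev(values)
z_outliers = [x for x in values if abs(x - m) / sd > 3]

# IQR rule: the quartiles are barely affected by the extreme value
q1, _, q3 = quantiles(values, n=4, method="inclusive")
iqr = q3 - q1
iqr_outliers = [x for x in values if x < q1 - 1.5 * iqr or x > q3 + 1.5 * iqr]

print(z_outliers, iqr_outliers)  # [] [100]
```

With the sample standard deviation, no z-score can exceed (n - 1) / sqrt(n), which is about 2.85 for n = 10, so a threshold of 3 can never fire on a sample this small.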

### Handling Outliers

Do NOT automatically remove outliers. Instead:

1. **Investigate**: Is this a data error, a genuine extreme value, or a different population?
2. **Data errors**: Fix or remove (e.g., negative ages, timestamps in year 1970)
3. **Genuine extremes**: Keep them but consider using robust statistics (median instead of mean)
4. **Different population**: Segment them out for separate analysis (e.g., enterprise vs. SMB customers)

**Report what you did**: "We excluded 47 records (0.3%) with transaction amounts >$50K, which represent bulk enterprise orders analyzed separately."

### Time Series Anomaly Detection

For detecting unusual values in a time series:

1. Compute expected value (moving average or same-period-last-year)
2. Compute deviation from expected
3. Flag deviations beyond a threshold (typically 2-3 standard deviations of the residuals)
4. Distinguish between point anomalies (single unusual value) and change points (sustained shift)
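Steps 1-3 can be sketched with a trailing moving average as the expected value. The `flag_anomalies` helper, its defaults, and the series are assumptions for illustration:

```python
from statistics import mean, stdev


def flag_anomalies(series, window=7, threshold=3.0):
    """Hypothetical helper: return indices whose residual exceeds the threshold."""
    # Expected value uses only earlier points, so a spike is not in its own baseline
    residuals = {t: series[t] - mean(series[t - window:t])
                 for t in range(window, len(series))}
    sd = stdev(list(residuals.values()))
    return [t for t, r in residuals.items() if abs(r) > threshold * sd]


series = [100, 102, 98, 101, 99, 103, 97] * 4  # synthetic: four stable weeks
series[20] = 160                               # inject a single spike

flagged = flag_anomalies(series)
print(flagged)  # [20]
```

For step 4, look at what follows the flag: a return to the prior level indicates a point anomaly, while values that stay at the new level indicate a change point. A trailing average adapts to a sustained shift within one window, so it stops flagging it quickly.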

## Hypothesis Testing Basics

### When to Use

Use hypothesis testing when you need to determine whether an observed difference is likely real or could be due to random chance. Common scenarios:

- A/B test results: Is variant B actually better than A?
- Before/after comparison: Did the product change actually move the metric?
- Segment comparison: Do enterprise customers really have higher retention?

### The Framework

1. **Null hypothesis (H0)**: There is no difference (the default assumption)
2. **Alternative hypothesis (H1)**: There is a difference
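3. **Choose significance level (alpha)**: Typically 0.05 (a 5% chance of a false positive when H0 is true); set it before looking at results
4. **Compute test statistic and p-value**
5. **Interpret**: If p < alpha, reject H0 (evidence of a real difference). Otherwise, fail to reject H0, which does not prove there is no difference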
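The steps above can be sketched for an A/B test with a pooled two-proportion z-test. The function name and the conversion counts are hypothetical:

```python
from math import sqrt
from statistics import NormalDist


def two_proportion_z(conv_a, n_a, conv_b, n_b):
    """Hypothetical helper: two-sided z-test. H0: equal conversion rates."""
    pooled = (conv_a + conv_b) / (n_a + n_b)  # shared rate under H0
    se = sqrt(pooled * (1 - pooled) * (1 / n_a + 1 / n_b))
    z = (conv_b / n_b - conv_a / n_a) / se
    p_value = 2 * (1 - NormalDist().cdf(abs(z)))
    return z, p_value


alpha = 0.05
z, p_value = two_proportion_z(1000, 10_000, 1100, 10_000)  # 10% vs 11%
reject_h0 = p_value < alpha
print(f"z={z:.2f}, p={p_value:.3f}, reject H0: {reject_h0}")
# z=2.31, p=0.021, reject H0: True
```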

### Common Tests

| Scenario | Test | When to Use |
|---|---|---|
| Compare two group means | t-test (independent) | Normal data, two groups |
| Compare two group proportions | z-test for proportions | Conversion rates, binary outcomes |
| Compare paired measurements | Paired t-test | Before/after on same entities |
| Compare 3+ group means | ANOVA | Multiple segments or variants |
| Non-normal data, two groups | Mann-Whitney U test | Skewed metrics, ordinal data |
| Association between categories | Chi-squared test | Two categorical variables |
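Assuming SciPy is available, most rows of the table map to a single `scipy.stats` call. The samples below are made up, and in practice you would pick one test per question rather than run them all:

```python
from scipy import stats

# Hypothetical samples for three independent groups
a = [12.1, 11.8, 12.6, 12.3, 11.9, 12.4]
b = [13.0, 13.4, 12.9, 13.6, 13.1, 13.3]
c = [12.5, 12.8, 12.2, 12.9, 12.6, 12.7]

# Hypothetical measurements on the same five entities
before = [20, 22, 19, 24, 21]
after = [23, 24, 22, 28, 23]

# Hypothetical 2x2 table: rows are segments, columns are retained / churned
table = [[900, 100], [850, 150]]
chi2, chi2_p, dof, expected = stats.chi2_contingency(table)

p_values = {
    "welch_t": stats.ttest_ind(a, b, equal_var=False).pvalue,
    "paired_t": stats.ttest_rel(before, after).pvalue,
    "anova": stats.f_oneway(a, b, c).pvalue,
    "mann_whitney": stats.mannwhitneyu(a, b, alternative="two-sided").pvalue,
    "chi_squared": chi2_p,
}
for name, p in p_values.items():
    print(f"{name}: p={p:.4f}")
```

A significant ANOVA says that at least one group mean differs, not which one.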

### Practical Significance vs. Statistical Significance

**Statistical significance** means a difference this large would be unlikely if there were no true effect.

**Practical significance** means the difference is large enough to matter for business decisions.

A difference can be statistically significant but practically meaningless (common with large samples). Always report:
- **Effect size**: How big is the difference? (e.g., "Variant B improved conversion by 0.3 percentage points")
- **Confidence interval**: What's the range of plausible true effects?
- **Business impact**: What does this translate to in revenue, users, or other business terms?
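A sketch that reports all three items for a conversion test, using a normal-approximation (Wald) interval. The counts, monthly traffic, and value per conversion are assumptions:

```python
from math import sqrt
from statistics import NormalDist

conv_a, n_a = 1000, 10_000  # hypothetical control
conv_b, n_b = 1100, 10_000  # hypothetical variant
monthly_visitors, value_per_conversion = 50_000, 40  # assumed business inputs

p_a, p_b = conv_a / n_a, conv_b / n_b
lift = p_b - p_a  # effect size

# Unpooled standard error, since the interval does not assume equal rates
se = sqrt(p_a * (1 - p_a) / n_a + p_b * (1 - p_b) / n_b)
margin = NormalDist().inv_cdf(0.975) * se  # 95% two-sided
low, high = lift - margin, lift + margin

print(f"Lift {lift * 100:.2f} pp, 95% CI {low * 100:.2f} to {high * 100:.2f} pp")
# Lift 1.00 pp, 95% CI 0.15 to 1.85 pp

# Translate the interval, not just the point estimate, into monthly revenue
impact = [x * monthly_visitors * value_per_conversion for x in (low, lift, high)]
```

Under these assumptions the monthly impact ranges from about $3K to $37K. Whether to ship may depend on whether the low end still justifies the cost.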

### Sample Size Considerations

- Small samples produce unreliable results, even with significant p-values
- Rule of thumb for proportions: Need at least 30 events per group for basic reliability
- For detecting small effects (e.g., 1% conversion rate change), you may need thousands of observations per group
- If your sample is small, say so: "With only 200 observations per group, we have limited power to detect effects smaller than X%"
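To estimate the required sample before running a test, a standard normal-approximation formula for two proportions works as a rough guide. The function name, baseline rates, and 80% power target are assumptions:

```python
from math import ceil, sqrt
from statistics import NormalDist


def sample_size_per_group(p1, p2, alpha=0.05, power=0.80):
    """Hypothetical helper: approximate n per group for a two-sided test."""
    z_alpha = NormalDist().inv_cdf(1 - alpha / 2)
    z_power = NormalDist().inv_cdf(power)
    p_bar = (p1 + p2) / 2
    numerator = (z_alpha * sqrt(2 * p_bar * (1 - p_bar))
                 + z_power * sqrt(p1 * (1 - p1) + p2 * (1 - p2))) ** 2
    return ceil(numerator / (p2 - p1) ** 2)


n_large_effect = sample_size_per_group(0.10, 0.15)  # 5-point lift
n_small_effect = sample_size_per_group(0.10, 0.11)  # 1-point lift
print(n_large_effect, n_small_effect)
```

From a 10% baseline, a 5-point lift needs roughly 700 observations per group and a 1-point lift needs roughly 15,000, because the required sample scales with about the inverse square of the effect size.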

## When to Be Cautious About Statistical Claims

### Correlation Is Not Causation

When you find a correlation, explicitly consider:
- **Reverse causation**: Maybe B causes A, not A causes B
- **Confounding variables**: Maybe C causes both A and B
- **Coincidence**: With enough variables, spurious correlations are inevitable

**What you can say**: "Users who use feature X have 30% higher retention"

**What you cannot say without more evidence**: "Feature X causes 30% higher retention"
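A small sketch of confounding with invented counts: engagement level is assumed to drive both feature adoption and retention, and the feature itself has no effect:

```python
# Hypothetical (engagement, uses_feature) -> (users, retained)
cohorts = {
    ("heavy", True): (800, 480), ("heavy", False): (200, 120),  # 60% either way
    ("light", True): (200, 40), ("light", False): (800, 160),   # 20% either way
}


def retention(uses_feature, engagement=None):
    """Retention for feature users or non-users, optionally within one stratum."""
    rows = [counts for (level, uses), counts in cohorts.items()
            if uses == uses_feature and engagement in (None, level)]
    return sum(kept for _, kept in rows) / sum(users for users, _ in rows)


print(retention(True), retention(False))                    # 0.52 0.28
print(retention(True, "heavy"), retention(False, "heavy"))  # 0.6 0.6
```

The overall gap disappears once users are compared within the same engagement level. Stratifying only handles confounders you have measured; a randomized experiment also handles the ones you have not.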

### Multiple Comparisons Problem

When you test many hypotheses, some will be "significant" by chance:
- Testing 20 metrics at alpha = 0.05 yields about 1 false positive on average, even when there are no real effects
- If you looked at many segments before finding one that's different, note that
- Adjust for multiple comparisons with Bonferroni correction (divide alpha by number of tests) or report how many tests were run
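A quick sketch of the arithmetic, assuming 20 independent tests with no real effects; the metric names and p-values are hypothetical:

```python
alpha, n_tests = 0.05, 20

expected_false_positives = alpha * n_tests
prob_any_false_positive = 1 - (1 - alpha) ** n_tests  # assumes independent tests
bonferroni_alpha = alpha / n_tests

print(f"{prob_any_false_positive:.0%}")  # 64%
print(f"{bonferroni_alpha:.4f}")         # 0.0025

# Hypothetical: the three of the 20 metrics that cleared the unadjusted 0.05
p_values = {"signups": 0.001, "session_length": 0.020, "shares": 0.045}
survivors = [name for name, p in p_values.items() if p < bonferroni_alpha]
print(survivors)  # ['signups']
```

Bonferroni is conservative: it limits false positives at the cost of missing some real effects.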

### Simpson's Paradox

A trend in aggregated data can reverse when data is segmented:
- Always check whether the conclusion holds across key segments
- Example: Overall conversion goes up while conversion goes down in every segment, because the traffic mix shifted toward a higher-converting segment
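The example can be made concrete with invented numbers for two hypothetical segments:

```python
# Hypothetical segment -> (visitors, conversions)
before = {"enterprise": (100, 30), "smb": (900, 90)}
after = {"enterprise": (500, 125), "smb": (500, 40)}


def overall_rate(period):
    return sum(c for _, c in period.values()) / sum(v for v, _ in period.values())


def segment_rates(period):
    return {seg: c / v for seg, (v, c) in period.items()}


print(segment_rates(before), overall_rate(before))
# {'enterprise': 0.3, 'smb': 0.1} 0.12
print(segment_rates(after), overall_rate(after))
# {'enterprise': 0.25, 'smb': 0.08} 0.165
```

Both segments convert worse, yet the total rises from 12% to 16.5% because enterprise grew from 10% to 50% of visitors.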

### Survivorship Bias

You can only analyze entities that "survived" to be in your dataset:
- Analyzing active users ignores those who churned
- Analyzing successful companies ignores those that failed
- Always ask: "Who is missing from this dataset, and would their inclusion change the conclusion?"

### Ecological Fallacy

Aggregate trends may not apply to individuals:
- "Countries with higher X have higher Y" does NOT mean "individuals with higher X have higher Y"
- Be careful about applying group-level findings to individual cases

### Anchoring on Specific Numbers

Be wary of false precision:
- "Churn will be 4.73% next quarter" implies more certainty than is warranted
- Prefer ranges: "We expect churn between 4% and 6% based on historical patterns"
- Round appropriately: "About 5%" is often more honest than "4.73%"
