---
name: validate-data
description: QA an analysis before sharing -- methodology, accuracy, and bias checks. Use when reviewing an analysis before a stakeholder presentation, spot-checking calculations and aggregation logic, verifying a SQL query's results look right, or assessing whether conclusions are actually supported by the data.
argument-hint: "<analysis to review>"
---

# /validate-data - Validate Analysis Before Sharing

> If you see unfamiliar placeholders or need to check which tools are connected, see [CONNECTORS.md](../../CONNECTORS.md).

Review an analysis for accuracy, methodology, and potential biases before sharing it with stakeholders, then generate a confidence assessment and improvement suggestions.

## Usage

```
/validate-data <analysis to review>
```

The analysis can be:
- A document or report in the conversation
- A file (markdown, notebook, spreadsheet)
- SQL queries and their results
- Charts and their underlying data
- A description of methodology and findings

## Workflow

### 1. Review Methodology and Assumptions

Examine:

- **Question framing**: Is the analysis answering the right question? Could the question be interpreted differently?
- **Data selection**: Are the right tables/datasets being used? Is the time range appropriate?
- **Population definition**: Is the analysis population correctly defined? Are there unintended exclusions?
- **Metric definitions**: Are metrics defined clearly and consistently? Do they match how stakeholders understand them?
- **Baseline and comparison**: Is the comparison fair? Are time periods, cohort sizes, and contexts comparable?

### 2. Run the Pre-Delivery QA Checklist

Work through the checklist below: data quality, calculation, reasonableness, and presentation checks.

### 3. Check for Common Analytical Pitfalls

Systematically review the analysis against the detailed pitfall catalog below (join explosion, survivorship bias, incomplete period comparison, denominator shifting, average of averages, timezone mismatches, selection bias).

### 4. Verify Calculations and Aggregations

Where possible, spot-check:

- Recalculate a few key numbers independently
- Verify that subtotals sum to totals
- Check that percentages sum to 100% (or close to it) where expected
- Confirm that YoY/MoM comparisons use the correct base periods
- Validate that filters are applied consistently across all metrics

Apply the result sanity-checking techniques below (magnitude checks, cross-validation, red-flag detection).
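
Several of these spot-checks are mechanical enough to script. A minimal sketch follows; the helper names, tolerances, and sample numbers are all hypothetical and should be adjusted to the report under review.

```python
import math


def check_subtotals(parts, total, rel_tol=1e-6):
    """Return True when the parts add up to the reported total."""
    return math.isclose(sum(parts), total, rel_tol=rel_tol)


def check_percentages(percentages, abs_tol=0.5):
    """Return True when shares sum to ~100; the tolerance (assumed) absorbs rounding."""
    return abs(sum(percentages) - 100) <= abs_tol


def mom_base_period(year, month):
    """Return the prior month, wrapping January back to the previous December."""
    return (year - 1, 12) if month == 1 else (year, month - 1)


def yoy_base_period(year, month):
    """Return the same month one year earlier."""
    return (year - 1, month)


# Hypothetical values copied from a report.
print(check_subtotals([120, 80, 50], 250))    # True
print(check_percentages([33.3, 33.3, 33.3]))  # True
print(mom_base_period(2024, 1))               # (2023, 12)
print(yoy_base_period(2024, 1))               # (2023, 1)
```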

### 5. Assess Visualizations

If the analysis includes charts:

- Do axes start at appropriate values (zero for bar charts)?
- Are scales consistent across comparison charts?
- Do chart titles accurately describe what's shown?
- Could the visualization mislead a quick reader?
- Are there truncated axes, inconsistent intervals, or 3D effects that distort perception?

### 6. Evaluate Narrative and Conclusions

Review whether:

- Conclusions are supported by the data shown
- Alternative explanations are acknowledged
- Uncertainty is communicated appropriately
- Recommendations follow logically from findings
- The level of confidence matches the strength of evidence

### 7. Suggest Improvements

Provide specific, actionable suggestions:

- Additional analyses that would strengthen the conclusions
- Caveats or limitations that should be noted
- Better visualizations or framings for key points
- Missing context that stakeholders would want

### 8. Generate Confidence Assessment

Rate the analysis on a 3-level scale:

**Ready to share** -- Analysis is methodologically sound, calculations verified, caveats noted. Minor suggestions for improvement but nothing blocking.

**Share with noted caveats** -- Analysis is largely correct but has specific limitations or assumptions that must be communicated to stakeholders. List the required caveats.

**Needs revision** -- Found specific errors, methodological issues, or missing analyses that should be addressed before sharing. List the required changes with priority order.

## Output Format

```
## Validation Report

### Overall Assessment: [Ready to share | Share with caveats | Needs revision]

### Methodology Review
[Findings about approach, data selection, definitions]

### Issues Found
1. [Severity: High/Medium/Low] [Issue description and impact]
2. ...

### Calculation Spot-Checks
- [Metric]: [Verified / Discrepancy found]
- ...

### Visualization Review
[Any issues with charts or visual presentation]

### Suggested Improvements
1. [Improvement and why it matters]
2. ...

### Required Caveats for Stakeholders
- [Caveat that must be communicated]
- ...
```

---

## Pre-Delivery QA Checklist

Run through this checklist before sharing any analysis with stakeholders.

### Data Quality Checks

- [ ] **Source verification**: Confirmed which tables/data sources were used. Are they the right ones for this question?
- [ ] **Freshness**: Data is current enough for the analysis. Noted the "as of" date.
- [ ] **Completeness**: No unexpected gaps in time series or missing segments.
- [ ] **Null handling**: Checked null rates in key columns. Nulls are handled appropriately (excluded, imputed, or flagged).
- [ ] **Deduplication**: Confirmed no double-counting from bad joins or duplicate source records.
- [ ] **Filter verification**: All WHERE clauses and filters are correct. No unintended exclusions.
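
The completeness, null, and deduplication checks can be sketched as small helpers. This assumes a non-empty list of row dictionaries at daily grain; the helper names, column names, and rows are hypothetical.

```python
from collections import Counter
from datetime import date, timedelta


def null_rate(rows, column):
    """Return the share of rows where the column is None."""
    return sum(row[column] is None for row in rows) / len(rows)


def duplicate_keys(rows, key):
    """Return key values that appear on more than one row."""
    counts = Counter(row[key] for row in rows)
    return sorted(value for value, n in counts.items() if n > 1)


def missing_days(rows, column):
    """Return days between the first and last observed date that have no rows."""
    seen = {row[column] for row in rows}
    start, end = min(seen), max(seen)
    span = (start + timedelta(days=i) for i in range((end - start).days + 1))
    return [day for day in span if day not in seen]


# Hypothetical rows with a duplicated order, null amounts, and a one-day gap.
rows = [
    {"order_id": 1, "day": date(2024, 1, 1), "amount": 10},
    {"order_id": 2, "day": date(2024, 1, 2), "amount": None},
    {"order_id": 2, "day": date(2024, 1, 2), "amount": None},
    {"order_id": 3, "day": date(2024, 1, 4), "amount": 25},
]

print(null_rate(rows, "amount"))         # 0.5
print(duplicate_keys(rows, "order_id"))  # [2]
print(missing_days(rows, "day"))         # [datetime.date(2024, 1, 3)]
```

`missing_days` only sees gaps inside the observed range, so data missing from the start or end of the window still needs the freshness check.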

### Calculation Checks

- [ ] **Aggregation logic**: GROUP BY includes all non-aggregated columns. Aggregation level matches the analysis grain.
- [ ] **Denominator correctness**: Rate and percentage calculations use the right denominator. Denominators are non-zero.
- [ ] **Date alignment**: Comparisons use the same time period length. Partial periods are excluded or noted.
- [ ] **Join correctness**: JOIN types are appropriate (INNER vs LEFT). Many-to-many joins haven't inflated counts.
- [ ] **Metric definitions**: Metrics match how stakeholders define them. Any deviations are noted.
- [ ] **Subtotals sum**: Parts add up to the whole where expected. If they don't, explain why (e.g., overlap).
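
Join type and denominator correctness are often the same bug. This sketch uses an in-memory SQLite database with hypothetical `users` and `orders` tables to show an INNER JOIN dropping non-buyers from the denominator of a conversion rate.

```python
import sqlite3

# Hypothetical schema and data: four users, two of whom placed an order.
conn = sqlite3.connect(":memory:")
conn.executescript("""
    CREATE TABLE users (id INTEGER PRIMARY KEY);
    CREATE TABLE orders (user_id INTEGER);
    INSERT INTO users VALUES (1), (2), (3), (4);
    INSERT INTO orders VALUES (1), (2);
""")

# 1.0 * avoids integer division; NULLIF turns a zero denominator into NULL.
QUERY = """
    SELECT 1.0 * COUNT(DISTINCT o.user_id) / NULLIF(COUNT(DISTINCT u.id), 0)
    FROM users u {join} orders o ON o.user_id = u.id
"""

inner_rate = conn.execute(QUERY.format(join="INNER JOIN")).fetchone()[0]
left_rate = conn.execute(QUERY.format(join="LEFT JOIN")).fetchone()[0]

print(inner_rate)  # 1.0: only buyers survive the join
print(left_rate)   # 0.5: all four users stay in the denominator
```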

### Reasonableness Checks

- [ ] **Magnitude**: Numbers are in a plausible range. Revenue isn't negative. Percentages are between 0-100%.
- [ ] **Trend continuity**: No unexplained jumps or drops in time series.
- [ ] **Cross-reference**: Key numbers match other known sources (dashboards, previous reports, finance data).
- [ ] **Order of magnitude**: Total revenue is in the right ballpark. User counts match known figures.
- [ ] **Edge cases**: What happens at the boundaries? Empty segments, zero-activity periods, new entities.

### Presentation Checks

- [ ] **Chart accuracy**: Bar charts start at zero. Axes are labeled. Scales are consistent across panels.
- [ ] **Number formatting**: Appropriate precision. Consistent currency/percentage formatting. Thousands separators where needed.
- [ ] **Title clarity**: Titles state the insight, not just the metric. Date ranges are specified.
- [ ] **Caveat transparency**: Known limitations and assumptions are stated explicitly.
- [ ] **Reproducibility**: Someone else could recreate this analysis from the documentation provided.

## Common Data Analysis Pitfalls

### Join Explosion

**The problem**: A one-to-many or many-to-many join silently multiplies rows, inflating counts and sums.

**How to detect**:
```sql
-- Check row count before and after join
SELECT COUNT(*) FROM table_a;  -- 1,000
SELECT COUNT(*) FROM table_a a JOIN table_b b ON a.id = b.a_id;  -- 3,500 (uh oh)
```

**How to prevent**:
- Always check row counts after joins
- If counts increase, investigate the join relationship (is it really 1:1, or is it 1:many or many:many?)
- Use `COUNT(DISTINCT a.id)` instead of `COUNT(*)` when counting entities through joins
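
`COUNT(DISTINCT a.id)` repairs counts but not sums. One option is to collapse `table_b` to one row per key before joining. The sketch below reuses the table names above in SQLite; the `amount` column and the rows are hypothetical.

```python
import sqlite3

# Hypothetical data: id 1 has three matches in table_b, id 2 has one.
conn = sqlite3.connect(":memory:")
conn.executescript("""
    CREATE TABLE table_a (id INTEGER PRIMARY KEY, amount INTEGER);
    CREATE TABLE table_b (a_id INTEGER);
    INSERT INTO table_a VALUES (1, 100), (2, 50);
    INSERT INTO table_b VALUES (1), (1), (1), (2);
""")

# Direct join: each table_a row repeats once per match, so the sum inflates.
exploded = conn.execute("""
    SELECT COUNT(*), COUNT(DISTINCT a.id), SUM(a.amount)
    FROM table_a a JOIN table_b b ON a.id = b.a_id
""").fetchone()

# Pre-aggregated join: table_b is reduced to one row per a_id first.
collapsed = conn.execute("""
    SELECT COUNT(*), COUNT(DISTINCT a.id), SUM(a.amount)
    FROM table_a a
    JOIN (SELECT a_id, COUNT(*) AS n FROM table_b GROUP BY a_id) b
      ON a.id = b.a_id
""").fetchone()

print(exploded)   # (4, 2, 350)
print(collapsed)  # (2, 2, 150)
```

`SUM(DISTINCT a.amount)` is not a safe substitute, because it also merges different entities that happen to share the same amount.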

### Survivorship Bias

**The problem**: Analyzing only entities that exist today, ignoring those that were deleted, churned, or failed.

**Examples**:
- Analyzing user behavior of "current users" misses churned users
- Looking at "companies using our product" ignores those who evaluated and left
- Studying properties of "successful" outcomes without "unsuccessful" ones

**How to prevent**: Ask "who is NOT in this dataset?" before drawing conclusions.
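
One way to answer that question is to diff the analyzed population against a source that keeps every entity. This sketch assumes such a source exists (a hypothetical signup log) and uses made-up session counts.

```python
from statistics import mean

# Hypothetical signup log: user id -> first-month sessions, for everyone who signed up.
signup_sessions = {1: 20, 2: 16, 3: 3, 4: 1}
# Hypothetical "current users" table: churned users 3 and 4 are gone.
current_ids = {1, 2}

# Who is NOT in the analyzed dataset?
missing_ids = set(signup_sessions) - current_ids

survivor_avg = mean(signup_sessions[i] for i in current_ids)
cohort_avg = mean(signup_sessions.values())

print(sorted(missing_ids))  # [3, 4]
print(survivor_avg)         # 18
print(cohort_avg)           # 10
```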

### Incomplete Period Comparison

**The problem**: Comparing a partial period to a full period.

**Examples**:
- "January revenue is $500K vs. December's $800K" -- but January isn't over yet
- "This week's signups are down" -- checked on Wednesday, comparing to a full prior week

**How to prevent**: Filter to complete periods, or truncate both periods to the same day of the month or the same number of elapsed days.
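
A minimal sketch of the same-day-of-month approach, using a hypothetical helper and made-up daily revenue in which January is only complete through the 15th:

```python
from datetime import date


def sum_through_day(daily, year, month, last_day):
    """Sum values for the given month from day 1 through last_day."""
    return sum(
        value
        for day, value in daily.items()
        if (day.year, day.month) == (year, month) and day.day <= last_day
    )


# Hypothetical data: December is complete, January stops at the 15th.
daily = {date(2023, 12, d): 100 for d in range(1, 32)}
daily.update({date(2024, 1, d): 110 for d in range(1, 16)})

jan_to_date = sum_through_day(daily, 2024, 1, 15)
dec_full = sum_through_day(daily, 2023, 12, 31)
dec_to_date = sum_through_day(daily, 2023, 12, 15)

print(f"{jan_to_date / dec_full - 1:+.0%}")     # -47%: partial vs. full month
print(f"{jan_to_date / dec_to_date - 1:+.0%}")  # +10%: same 15 days
```

Equal-length windows can still contain different numbers of weekdays and holidays, which is worth a caveat for metrics with a weekly pattern.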

### Denominator Shifting

**The problem**: The denominator changes between periods, making rates incomparable.

**Examples**:
- Conversion rate improves because you changed how you count "eligible" users
- Churn rate changes because the definition of "active" was updated

**How to prevent**: Use consistent definitions across all compared periods. Note any definition changes.
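
When a definition has changed, recomputing every period under each definition shows whether the movement is real. In this sketch the two definitions of "eligible" (`visitors` and `engaged`) and all counts are hypothetical.

```python
# Hypothetical counts: behavior is identical in both quarters.
periods = {
    "Q3": {"visitors": 1000, "engaged": 600, "converted": 60},
    "Q4": {"visitors": 1000, "engaged": 600, "converted": 60},
}


def conversion(period, eligible):
    """Return conversions divided by the chosen definition of eligible users."""
    counts = periods[period]
    return counts["converted"] / counts[eligible]


# Mixed definitions: an apparent improvement caused only by the denominator.
mixed = (conversion("Q3", "visitors"), conversion("Q4", "engaged"))
# One definition at a time: the rate is flat either way.
old_definition = (conversion("Q3", "visitors"), conversion("Q4", "visitors"))
new_definition = (conversion("Q3", "engaged"), conversion("Q4", "engaged"))

print(mixed)           # (0.06, 0.1)
print(old_definition)  # (0.06, 0.06)
print(new_definition)  # (0.1, 0.1)
```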

### Average of Averages

**The problem**: Averaging pre-computed averages gives wrong results when group sizes differ.

**Example**:
- Group A: 100 users, average revenue $50
- Group B: 10 users, average revenue $200
- Wrong: Average of averages = ($50 + $200) / 2 = $125
- Right: Weighted average = (100 × $50 + 10 × $200) / 110 = $63.64

**How to prevent**: Always aggregate from raw data. Never average pre-aggregated averages.
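
The Group A and Group B figures can be reproduced with a short sketch; the `weighted_average` helper is hypothetical and assumes each group's size is known.

```python
def weighted_average(groups):
    """Combine (size, average) pairs by rebuilding the overall total first."""
    total = sum(size * average for size, average in groups)
    count = sum(size for size, _ in groups)
    return total / count


# (users, average revenue) for Group A and Group B.
groups = [(100, 50), (10, 200)]

# Unweighted: treats 10 users as if they counted as much as 100.
unweighted = sum(average for _, average in groups) / len(groups)
weighted = weighted_average(groups)

print(unweighted)          # 125.0
print(round(weighted, 2))  # 63.64
```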

### Timezone Mismatches

**The problem**: Different data sources use different timezones, causing misalignment.

**Examples**:
- Event timestamps in UTC vs. user-facing dates in local time
- Daily rollups that use different cutoff times

**How to prevent**: Standardize all timestamps to a single timezone (UTC recommended) before analysis. Document the timezone used.
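
A minimal sketch of how the choice of timezone moves events across a daily cutoff. The helper and timestamps are hypothetical, and the fixed UTC-8 offset is a simplifying assumption that ignores daylight saving time.

```python
from collections import Counter
from datetime import datetime, timedelta, timezone

# Assumption: a fixed offset stands in for the local timezone (no DST).
LOCAL = timezone(timedelta(hours=-8))


def daily_counts(timestamps, tz):
    """Convert every timestamp to one timezone, then count events per date."""
    if any(ts.tzinfo is None for ts in timestamps):
        raise ValueError("naive timestamp: source timezone is unknown")
    return Counter(ts.astimezone(tz).date().isoformat() for ts in timestamps)


# Hypothetical events 90 minutes apart, logged by sources in different timezones.
events = [
    datetime(2024, 3, 1, 2, 30, tzinfo=timezone.utc),
    datetime(2024, 2, 29, 20, 0, tzinfo=LOCAL),
]

# Without conversion, the two events land in different months.
mixed = Counter(ts.date().isoformat() for ts in events)

print(dict(mixed))                               # {'2024-03-01': 1, '2024-02-29': 1}
print(dict(daily_counts(events, timezone.utc)))  # {'2024-03-01': 2}
print(dict(daily_counts(events, LOCAL)))         # {'2024-02-29': 2}
```

For real local times, a named zone from the standard library's `zoneinfo.ZoneInfo` handles daylight saving transitions.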

### Selection Bias in Segmentation

**The problem**: Segments are defined by the outcome you're measuring, or by a behavior users self-select into, so the comparison is circular or confounded.

**Examples**:
- "Users who completed onboarding have higher retention" -- obviously, they self-selected
- "Power users generate more revenue" -- they became power users BY generating revenue

**How to prevent**: Define segments based on pre-treatment characteristics, not outcomes.
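
The "power users" case can be sketched by segmenting the same users both ways. The field names, thresholds, and values are hypothetical; `prior_sessions` is assumed to be measured before the revenue window opens.

```python
from statistics import mean

# Hypothetical users: earlier activity and later revenue.
users = [
    {"prior_sessions": 30, "revenue": 10},
    {"prior_sessions": 25, "revenue": 90},
    {"prior_sessions": 5, "revenue": 80},
    {"prior_sessions": 2, "revenue": 20},
]


def revenue_gap(rows, in_segment):
    """Return mean revenue inside the segment minus mean revenue outside it."""
    inside = mean(row["revenue"] for row in rows if in_segment(row))
    outside = mean(row["revenue"] for row in rows if not in_segment(row))
    return inside - outside


# Circular: the segment is built from the outcome, so a gap is guaranteed.
circular_gap = revenue_gap(users, lambda row: row["revenue"] >= 50)
# Pre-period: the segment is fixed before the outcome is observed.
pre_period_gap = revenue_gap(users, lambda row: row["prior_sessions"] >= 20)

print(circular_gap)    # 70
print(pre_period_gap)  # 0
```

A pre-period segment removes the circularity, but any remaining gap is still a correlation rather than proof of cause.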

### Other Statistical Traps

- **Simpson's paradox**: Trend reverses when data is aggregated vs. segmented
- **Correlation presented as causation** without supporting evidence
- **Small sample sizes** leading to unreliable conclusions
- **Outliers disproportionately affecting averages** (should medians be used instead?)
- **Multiple testing / cherry-picking** significant results
- **Look-ahead bias**: Explaining or predicting past events with information that was not available at the time
- **Cherry-picked time ranges** that favor a particular narrative
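
Two of these traps are easy to see numerically. The sketch below uses hypothetical conversion counts for Simpson's paradox, and for multiple testing it assumes 20 independent tests at a 0.05 threshold with no real effects.

```python
# Hypothetical (conversions, visitors) per variant and device.
results = {
    "A": {"desktop": (90, 100), "mobile": (90, 300)},
    "B": {"desktop": (240, 300), "mobile": (20, 100)},
}


def segment_rate(variant, device):
    """Return the conversion rate within one device segment."""
    conversions, visitors = results[variant][device]
    return conversions / visitors


def overall_rate(variant):
    """Return the conversion rate pooled across devices."""
    segments = results[variant].values()
    return sum(c for c, _ in segments) / sum(v for _, v in segments)


# A wins each segment but loses overall, because most of its traffic is mobile.
print(segment_rate("A", "desktop"), segment_rate("B", "desktop"))  # 0.9 0.8
print(segment_rate("A", "mobile"), segment_rate("B", "mobile"))    # 0.3 0.2
print(overall_rate("A"), overall_rate("B"))                        # 0.45 0.65

# Chance of at least one false positive (assumes independent tests, no true effect).
false_positive_chance = 1 - (1 - 0.05) ** 20
print(round(false_positive_chance, 2))  # 0.64
```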

## Result Sanity Checking

### Magnitude Checks

For any key number in your analysis, verify it passes the "smell test":

| Metric Type | Sanity Check |
|---|---|
| User counts | Does this match known MAU/DAU figures? |
| Revenue | Is this in the right order of magnitude vs. known ARR? |
| Conversion rates | Is this between 0% and 100%? Does it match dashboard figures? |
| Growth rates | Is 50%+ MoM growth realistic, or is there a data issue? |
| Averages | Is the average reasonable given what you know about the distribution? |
| Percentages | Do segment percentages sum to ~100%? |
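
The revenue check can be expressed as a ratio against a trusted reference. In this sketch the helper, the factor of 2, and the ARR figure are assumptions, as is using ARR / 12 as a rough monthly reference.

```python
def within_factor(value, reference, factor=2.0):
    """Return True when value is between reference / factor and reference * factor."""
    if value <= 0 or reference <= 0:
        return False
    return 1 / factor <= value / reference <= factor


# Hypothetical ARR, divided by 12 for a rough monthly reference.
monthly_reference = 12_000_000 / 12

print(within_factor(950_000, monthly_reference))     # True
print(within_factor(95_000_000, monthly_reference))  # False: e.g., cents read as dollars
```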

### Cross-Validation Techniques

1. **Calculate the same metric two different ways** and verify they match
2. **Spot-check individual records** -- pick a few specific entities and trace their data manually
3. **Compare to known benchmarks** -- match against published dashboards, finance reports, or prior analyses
4. **Reverse engineer** -- if total revenue is X, does an independently sourced per-user revenue times the user count approximately equal X?
5. **Boundary checks** -- what happens when you filter to a single day, a single user, or a single category? Are those micro-results sensible?
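
As a sketch of the first technique, computing one total in SQL and again in Python can expose a filter that silently drops rows. The `payments` table and its rows are hypothetical, and NULL `user_type` rows are assumed to belong in the total.

```python
import sqlite3

# Hypothetical (user_type, amount) rows; one user_type was never filled in.
payments = [("external", 100), ("internal", 40), (None, 60)]

conn = sqlite3.connect(":memory:")
conn.execute("CREATE TABLE payments (user_type TEXT, amount INTEGER)")
conn.executemany("INSERT INTO payments VALUES (?, ?)", payments)

# Method 1: in SQL, NULL != 'internal' yields NULL, so WHERE drops that row.
sql_total = conn.execute(
    "SELECT SUM(amount) FROM payments WHERE user_type != 'internal'"
).fetchone()[0]

# Method 2: in Python, None != "internal" is True, so the row is kept.
python_total = sum(amount for user_type, amount in payments if user_type != "internal")

# Reconciled query (assumes NULL user types should count).
fixed_total = conn.execute(
    "SELECT SUM(amount) FROM payments "
    "WHERE user_type IS NULL OR user_type != 'internal'"
).fetchone()[0]

print(sql_total, python_total, fixed_total)  # 100 160 160
```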

### Red Flags That Warrant Investigation

- Any metric that changed by more than 50% period-over-period without an obvious cause
- Counts or sums that are exact round numbers (suggests a filter or default value issue)
- Rates exactly at 0% or 100% (may indicate incomplete data)
- Results that perfectly confirm the hypothesis (reality is usually messier)
- Identical values across time periods or segments (suggests the query is ignoring a dimension)
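
The numeric red flags can be scanned for automatically. A minimal sketch, assuming rates are stored as fractions from 0 to 1 and treating multiples of 1,000 as "round"; the function name and sample series are hypothetical.

```python
def red_flags(series, is_rate=False):
    """Return descriptions of suspicious patterns in a period-ordered series."""
    flags = []
    # Period-over-period change above 50% (skipped when the prior value is zero).
    for prev, curr in zip(series, series[1:]):
        if prev != 0 and abs(curr - prev) / abs(prev) > 0.5:
            flags.append(f"jump: {prev} -> {curr}")
    # Every period has the same value.
    if len(series) > 1 and len(set(series)) == 1:
        flags.append("identical values")
    for value in series:
        if is_rate and value in (0, 1):
            flags.append(f"boundary rate: {value}")
        # Assumption: "round" means a nonzero multiple of 1,000.
        elif not is_rate and value != 0 and value % 1000 == 0:
            flags.append(f"round number: {value}")
    return flags


print(red_flags([1180, 1245, 2000]))  # ['jump: 1245 -> 2000', 'round number: 2000']
print(red_flags([0.31, 0.31, 0.31], is_rate=True))  # ['identical values']
```

A flag is a prompt to investigate, not evidence of an error; a launch or an outage can explain a large jump.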

## Documentation Standards for Reproducibility

### Analysis Documentation Template

Every non-trivial analysis should include:

```markdown
## Analysis: [Title]

### Question
[The specific question being answered]

### Data Sources
- Table: [schema.table_name] (as of [date])
- Table: [schema.other_table] (as of [date])
- File: [filename] (source: [where it came from])

### Definitions
- [Metric A]: [Exactly how it's calculated]
- [Segment X]: [Exactly how membership is determined]
- [Time period]: [Start date] to [end date], [timezone]

### Methodology
1. [Step 1 of the analysis approach]
2. [Step 2]
3. [Step 3]

### Assumptions and Limitations
- [Assumption 1 and why it's reasonable]
- [Limitation 1 and its potential impact on conclusions]

### Key Findings
1. [Finding 1 with supporting evidence]
2. [Finding 2 with supporting evidence]

### SQL Queries
[All queries used, with comments]

### Caveats
- [Things the reader should know before acting on this]
```

### Code Documentation

For any code (SQL, Python) that may be reused:

```python
"""
Analysis: Monthly Cohort Retention
Author: [Name]
Date: [Date]
Data Source: events table, users table
Last Validated: [Date] -- results matched dashboard within 2%

Purpose:
    Calculate monthly user retention cohorts based on first activity date.

Assumptions:
    - "Active" means at least one event in the month
    - Excludes test/internal accounts (user_type != 'internal')
    - Uses UTC dates throughout

Output:
    Cohort retention matrix with cohort_month rows and months_since_signup columns.
    Values are retention rates (0-100%).
"""
```

### Version Control for Analyses

- Save queries and code in version control (git) or a shared docs system
- Note the date of the data snapshot used
- If an analysis is re-run with updated data, document what changed and why
- Link to prior versions of recurring analyses for trend comparison

## Examples

```
/validate-data Review this quarterly revenue analysis before I send it to the exec team: [analysis]
```

```
/validate-data Check my churn analysis -- I'm comparing Q4 churn rates to Q3 but Q4 has a shorter measurement window
```

```
/validate-data Here's a SQL query and its results for our conversion funnel. Does the logic look right? [query + results]
```

## Tips

- Run /validate-data before any high-stakes presentation or decision
- Even quick analyses benefit from a sanity check -- it takes a minute and can save your credibility
- If the validation finds issues, fix them and re-validate
- Share the validation output alongside your analysis to build stakeholder confidence
