---
name: write-query
description: Write optimized SQL for your dialect with best practices. Use when translating a natural-language data need into SQL, building a multi-CTE query with joins and aggregations, optimizing a query against a large partitioned table, or getting dialect-specific syntax for Snowflake, BigQuery, Postgres, etc.
argument-hint: "<description of what data you need>"
---

# /write-query - Write Optimized SQL

> If you see unfamiliar placeholders or need to check which tools are connected, see [CONNECTORS.md](../../CONNECTORS.md).

Write a SQL query from a natural language description, optimized for your specific SQL dialect and following best practices.

## Usage

```
/write-query <description of what data you need>
```

## Workflow

### 1. Understand the Request

Parse the user's description to identify:

- **Output columns**: What fields should the result include?
- **Filters**: What conditions limit the data (time ranges, segments, statuses)?
- **Aggregations**: Are there GROUP BY operations, counts, sums, averages?
- **Joins**: Does this require combining multiple tables?
- **Ordering**: How should results be sorted?
- **Limits**: Is there a top-N or sample requirement?
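
Each item in this checklist usually maps to one SQL clause. A minimal sketch for the request "top 2 customers by completed order spend", run on SQLite through Python's `sqlite3` module; the tables, columns, and rows are hypothetical.

```python
import sqlite3

conn = sqlite3.connect(":memory:")
# Hypothetical schema and rows, for illustration only.
conn.executescript("""
CREATE TABLE customers (customer_id INTEGER, name TEXT);
CREATE TABLE orders (order_id INTEGER, customer_id INTEGER, status TEXT, amount INTEGER);
INSERT INTO customers VALUES (1, 'Ann'), (2, 'Bo'), (3, 'Cy');
INSERT INTO orders VALUES
    (1, 1, 'complete', 50), (2, 1, 'complete', 30), (3, 2, 'complete', 100),
    (4, 3, 'complete', 20), (5, 3, 'cancelled', 500);
""")

query = """
SELECT cust.name, SUM(ord.amount) AS total_spend  -- output columns
FROM orders AS ord
JOIN customers AS cust                            -- join
    ON cust.customer_id = ord.customer_id
WHERE ord.status = 'complete'                     -- filter
GROUP BY cust.customer_id, cust.name              -- aggregation
ORDER BY total_spend DESC                         -- ordering
LIMIT 2                                           -- limit
"""
top_customers = conn.execute(query).fetchall()
print(top_customers)  # [('Bo', 100), ('Ann', 80)]
```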

### 2. Determine SQL Dialect

If the user's SQL dialect is not already known, ask which they use:

- **PostgreSQL** (including Aurora PostgreSQL, RDS for PostgreSQL, Supabase, Neon)
- **Snowflake**
- **BigQuery** (Google Cloud)
- **Redshift** (Amazon)
- **Databricks SQL**
- **MySQL** (including Aurora MySQL, PlanetScale)
- **SQL Server** (Microsoft)
- **DuckDB**
- **SQLite**
- **Other** (ask for specifics)

Remember the dialect for future queries in the same session.

### 3. Discover Schema (If Warehouse Connected)

If a data warehouse MCP server is connected:

1. Search for relevant tables based on the user's description
2. Inspect column names, types, and relationships
3. Check for partitioning or clustering keys that affect performance
4. Look for pre-built views or materialized views that might simplify the query
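
The exact calls depend on the connected MCP server, so the following is only a sketch of the same lookups against SQLite's own catalog. The schema and helper names are hypothetical, and indexes stand in for partitioning or clustering keys, which SQLite does not have.

```python
import sqlite3

conn = sqlite3.connect(":memory:")
# Hypothetical schema, for illustration only.
conn.executescript("""
CREATE TABLE orders (order_id INTEGER PRIMARY KEY, order_date TEXT, status TEXT);
CREATE TABLE users (user_id INTEGER PRIMARY KEY);
CREATE INDEX idx_orders_date ON orders (order_date);
CREATE VIEW daily_orders AS
    SELECT order_date, COUNT(*) AS order_count FROM orders GROUP BY order_date;
""")


def find_objects(conn, keyword):
    """Hypothetical helper: tables and views whose name contains keyword."""
    return conn.execute(
        "SELECT type, name FROM sqlite_master "
        "WHERE type IN ('table', 'view') AND name LIKE ? ORDER BY name",
        (f"%{keyword}%",),
    ).fetchall()


def describe(conn, table):
    """Hypothetical helper: column names and declared types, in table order."""
    return conn.execute(
        "SELECT name, type FROM pragma_table_info(?) ORDER BY cid", (table,)
    ).fetchall()


def list_indexes(conn, table):
    """Hypothetical helper: indexes, the SQLite stand-in for partition keys."""
    rows = conn.execute(
        "SELECT name FROM sqlite_master WHERE type = 'index' AND tbl_name = ?",
        (table,),
    )
    return [name for (name,) in rows]


print(find_objects(conn, "order"))
print(describe(conn, "orders"))
print(list_indexes(conn, "orders"))
```

Most of the other dialects expose table and column metadata through `INFORMATION_SCHEMA` views instead.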

### 4. Write the Query

Follow these best practices:

**Structure:**
- Use CTEs (WITH clauses) for readability when queries have multiple logical steps
- Write one CTE per logical transformation or data source
- Name CTEs descriptively (e.g., `daily_signups`, `active_users`, `revenue_by_product`)
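
A minimal sketch of this structure on SQLite: three named CTEs, each doing one step, that report how many signups per day went on to log an event. The `users` and `events` tables, the `daily_activations` name, and the rows are hypothetical.

```python
import sqlite3

conn = sqlite3.connect(":memory:")
# Hypothetical schema and rows, for illustration only.
conn.executescript("""
CREATE TABLE users (user_id INTEGER, signup_date TEXT);
CREATE TABLE events (user_id INTEGER);
INSERT INTO users VALUES (1, '2024-01-01'), (2, '2024-01-01'), (3, '2024-01-02');
INSERT INTO events VALUES (1), (1);
""")

query = """
WITH daily_signups AS (
    SELECT signup_date, COUNT(*) AS signups
    FROM users
    GROUP BY signup_date
),
active_users AS (
    -- One row per user, so repeat events are not double counted
    SELECT DISTINCT user_id
    FROM events
),
daily_activations AS (
    SELECT usr.signup_date, COUNT(*) AS activated
    FROM users AS usr
    JOIN active_users AS act ON act.user_id = usr.user_id
    GROUP BY usr.signup_date
)
SELECT sig.signup_date, sig.signups, COALESCE(actv.activated, 0) AS activated
FROM daily_signups AS sig
-- LEFT JOIN keeps days on which no signup became active
LEFT JOIN daily_activations AS actv ON actv.signup_date = sig.signup_date
ORDER BY sig.signup_date
"""
activation = conn.execute(query).fetchall()
print(activation)  # [('2024-01-01', 2, 1), ('2024-01-02', 1, 0)]
```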

**Performance:**
- Never use `SELECT *` in production queries -- specify only needed columns
- Filter early (push WHERE clauses as close to the base tables as possible)
- Filter on the partition column when the table is partitioned (especially by date) so the engine can skip unneeded partitions
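- Prefer `EXISTS` over `IN` for subqueries with large result sets (many optimizers plan them the same way), and `NOT EXISTS` over `NOT IN`, which returns no rows if the subquery yields a NULL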
- Match the JOIN type to the intent (don't use LEFT JOIN when unmatched rows should be dropped and INNER JOIN is correct)
- Avoid correlated subqueries when a JOIN or window function works
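- Check for exploding joins: a many-to-many join multiplies rows and inflates sums and counts, so aggregate or deduplicate each side to the join key first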
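
Two of these pitfalls change results, not just speed. A minimal sketch on SQLite, with hypothetical tables and rows, of a many-to-many join inflating a sum and of `NOT IN` returning nothing when the subquery contains a NULL:

```python
import sqlite3

conn = sqlite3.connect(":memory:")
# Hypothetical schema and rows, for illustration only.
conn.executescript("""
CREATE TABLE orders (order_id INTEGER);
CREATE TABLE items (order_id INTEGER, sku TEXT);
CREATE TABLE payments (order_id INTEGER, amount INTEGER);
CREATE TABLE refunds (order_id INTEGER);
INSERT INTO orders VALUES (1), (2);
INSERT INTO items VALUES (1, 'a'), (1, 'b'), (2, 'c');
INSERT INTO payments VALUES (1, 60), (1, 40), (2, 50);
INSERT INTO refunds VALUES (1), (NULL);
""")

# Order 1 has 2 items and 2 payments, so the join yields 4 rows for it.
(inflated,) = conn.execute("""
SELECT SUM(pay.amount)
FROM payments AS pay
JOIN items AS itm ON itm.order_id = pay.order_id
""").fetchone()

# Collapse each side to one row per order before joining.
(correct,) = conn.execute("""
WITH paid AS (
    SELECT order_id, SUM(amount) AS amount FROM payments GROUP BY order_id
),
item_counts AS (
    SELECT order_id, COUNT(*) AS item_count FROM items GROUP BY order_id
)
SELECT SUM(paid.amount)
FROM paid
JOIN item_counts AS cnt ON cnt.order_id = paid.order_id
""").fetchone()

# 2 NOT IN (1, NULL) evaluates to NULL, so order 2 is filtered out too.
not_in = conn.execute("""
SELECT order_id FROM orders
WHERE order_id NOT IN (SELECT order_id FROM refunds)
""").fetchall()

# The NULL row never satisfies the equality, so order 2 is kept.
not_exists = conn.execute("""
SELECT ord.order_id FROM orders AS ord
WHERE NOT EXISTS (SELECT 1 FROM refunds AS rfd WHERE rfd.order_id = ord.order_id)
""").fetchall()

print(inflated, correct)   # 250 150
print(not_in, not_exists)  # [] [(2,)]
```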

**Readability:**
- Add comments explaining the "why" for non-obvious logic
- Use consistent indentation and formatting
- Alias tables with meaningful short names (not just `a`, `b`, `c`)
- Put each major clause on its own line
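
A small before-and-after sketch on SQLite: both queries return the same rows, but only the second follows these rules. The schema and the "zero-amount orders are test transactions" rule are hypothetical.

```python
import sqlite3

conn = sqlite3.connect(":memory:")
# Hypothetical schema and rows, for illustration only.
conn.executescript("""
CREATE TABLE users (user_id INTEGER, name TEXT);
CREATE TABLE orders (user_id INTEGER, amount INTEGER);
INSERT INTO users VALUES (1, 'Ann'), (2, 'Bo');
INSERT INTO orders VALUES (1, 10), (1, 0), (2, 5), (2, 7);
""")

terse = (
    "select a.name,count(*) from users a join orders b on a.user_id=b.user_id "
    "where b.amount>0 group by a.name order by 1"
)

readable = """
SELECT
    usr.name,
    COUNT(*) AS order_count
FROM users AS usr
JOIN orders AS ord ON ord.user_id = usr.user_id
-- Assumed business rule: zero-amount orders are test transactions
WHERE ord.amount > 0
GROUP BY usr.name
ORDER BY usr.name
"""

print(conn.execute(readable).fetchall())  # [('Ann', 1), ('Bo', 2)]
```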

**Dialect-specific optimizations:**
- Apply dialect-specific syntax and functions (see `sql-queries` skill for details)
- Use dialect-appropriate date functions, string functions, and window syntax
- Point out dialect-specific performance features that apply to the query (e.g., Snowflake clustering, BigQuery partitioning)
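
Date arithmetic shows how far the dialects diverge. A sketch of one common way to write "N days ago" in each; the `days_ago` helper and dictionary keys are hypothetical, and only the SQLite form is executed here.

```python
import sqlite3

# One common spelling per dialect; most dialects accept alternatives.
DAYS_AGO = {
    "postgresql": "CURRENT_DATE - INTERVAL '{n} days'",
    "snowflake": "DATEADD(day, -{n}, CURRENT_DATE())",
    "bigquery": "DATE_SUB(CURRENT_DATE(), INTERVAL {n} DAY)",
    "redshift": "DATEADD(day, -{n}, CURRENT_DATE)",
    "databricks": "date_sub(current_date(), {n})",
    "mysql": "DATE_SUB(CURDATE(), INTERVAL {n} DAY)",
    "sqlserver": "DATEADD(day, -{n}, CAST(GETDATE() AS date))",
    "duckdb": "CURRENT_DATE - INTERVAL {n} DAY",
    "sqlite": "date('now', '-{n} days')",
}


def days_ago(dialect: str, n: int) -> str:
    """Hypothetical helper: SQL expression for the date n days before today."""
    if dialect not in DAYS_AGO:
        raise ValueError(f"unknown dialect {dialect!r}: ask for specifics")
    # int() ensures only a number is interpolated into the SQL text.
    return DAYS_AGO[dialect].format(n=int(n))


conn = sqlite3.connect(":memory:")
(cutoff,) = conn.execute("SELECT " + days_ago("sqlite", 30)).fetchone()
print(days_ago("bigquery", 30))  # DATE_SUB(CURRENT_DATE(), INTERVAL 30 DAY)
```

The result type also varies: the PostgreSQL form returns a timestamp, while the SQLite form returns a `YYYY-MM-DD` string.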

### 5. Present the Query

Provide:

1. **The complete query** in a SQL code block with syntax highlighting
2. **Brief explanation** of what each CTE or section does
3. **Performance notes** if relevant (expected cost, partition usage, potential bottlenecks)
4. **Modification suggestions** -- how to adjust for common variations (different time range, different granularity, additional filters)

### 6. Offer to Execute

If a data warehouse is connected, offer to run the query and analyze the results. If the user wants to run it themselves, the query is ready to copy-paste.

## Examples

**Simple aggregation:**
```
/write-query Count of orders by status for the last 30 days
```
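
One query this request might produce, sketched on SQLite. The `orders` schema and rows are hypothetical, "last 30 days" is read as the 30 full days before a reference date, and a fixed `as_of` parameter replaces today's date so the result is repeatable.

```python
import sqlite3

conn = sqlite3.connect(":memory:")
# Hypothetical schema and rows, for illustration only.
conn.executescript("""
CREATE TABLE orders (order_date TEXT, status TEXT);
INSERT INTO orders VALUES
    ('2024-02-29', 'shipped'), ('2024-03-01', 'shipped'), ('2024-03-15', 'shipped'),
    ('2024-03-30', 'pending'), ('2024-03-31', 'pending');
""")

query = """
SELECT status, COUNT(*) AS order_count
FROM orders
-- Half-open range: 30 full days, excluding the partial as_of day
WHERE order_date >= date(:as_of, '-30 days')
  AND order_date < :as_of
GROUP BY status
ORDER BY order_count DESC
"""
by_status = conn.execute(query, {"as_of": "2024-03-31"}).fetchall()
print(by_status)  # [('shipped', 2), ('pending', 1)]
```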

**Complex analysis:**
```
/write-query Cohort retention analysis -- group users by their signup month, then show what percentage are still active (had at least one event) at 1, 3, 6, and 12 months after signup
```
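
One query this request might produce, sketched on SQLite. It assumes "active at N months" means at least one event in the Nth calendar month after the signup month; the schema and rows are hypothetical.

```python
import sqlite3

conn = sqlite3.connect(":memory:")
# Hypothetical schema and rows, for illustration only.
conn.executescript("""
CREATE TABLE users (user_id INTEGER, signup_date TEXT);
CREATE TABLE events (user_id INTEGER, event_date TEXT);
INSERT INTO users VALUES (1, '2024-01-05'), (2, '2024-01-20'), (3, '2024-02-10');
INSERT INTO events VALUES
    (1, '2024-02-01'), (1, '2024-02-15'), (1, '2024-04-02'),
    (2, '2024-07-09'), (3, '2024-03-03'), (3, '2025-02-01');
""")

query = """
WITH cohorts AS (
    -- year * 12 + month turns month differences into plain subtraction
    SELECT user_id,
           strftime('%Y-%m', signup_date) AS cohort_month,
           CAST(strftime('%Y', signup_date) AS INTEGER) * 12
             + CAST(strftime('%m', signup_date) AS INTEGER) AS signup_idx
    FROM users
),
monthly_activity AS (
    SELECT DISTINCT user_id,
           CAST(strftime('%Y', event_date) AS INTEGER) * 12
             + CAST(strftime('%m', event_date) AS INTEGER) AS event_idx
    FROM events
),
offsets AS (
    -- LEFT JOIN keeps users with no events in the denominator
    SELECT coh.cohort_month, coh.user_id,
           act.event_idx - coh.signup_idx AS months_since
    FROM cohorts AS coh
    LEFT JOIN monthly_activity AS act ON act.user_id = coh.user_id
)
SELECT cohort_month,
       COUNT(DISTINCT user_id) AS cohort_size,
       ROUND(100.0 * COUNT(DISTINCT CASE WHEN months_since = 1 THEN user_id END)
             / COUNT(DISTINCT user_id), 1) AS pct_month_1,
       ROUND(100.0 * COUNT(DISTINCT CASE WHEN months_since = 3 THEN user_id END)
             / COUNT(DISTINCT user_id), 1) AS pct_month_3,
       ROUND(100.0 * COUNT(DISTINCT CASE WHEN months_since = 6 THEN user_id END)
             / COUNT(DISTINCT user_id), 1) AS pct_month_6,
       ROUND(100.0 * COUNT(DISTINCT CASE WHEN months_since = 12 THEN user_id END)
             / COUNT(DISTINCT user_id), 1) AS pct_month_12
FROM offsets
GROUP BY cohort_month
ORDER BY cohort_month
"""
retention = conn.execute(query).fetchall()
for row in retention:
    print(row)
```

A cohort too recent to have reached a given month shows 0% here; a production version would likely return NULL for those cells.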

**Performance-critical:**
```
/write-query We have a 500M row events table partitioned by date. Find the top 100 users by event count in the last 7 days with their most recent event type.
```
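
One query this request might produce, sketched on SQLite 3.25 or later (needed for window functions). The column names, rows, and the `as_of` and `top_n` parameters are hypothetical, and `event_date` is assumed to be the partition column; SQLite has no partitions, so this shows only the query shape.

```python
import sqlite3

conn = sqlite3.connect(":memory:")
# Hypothetical schema and rows, for illustration only.
conn.executescript("""
CREATE TABLE events (user_id INTEGER, event_type TEXT, event_date TEXT, event_ts TEXT);
INSERT INTO events VALUES
    (1, 'view',  '2024-03-02', '2024-03-02 10:00'),
    (1, 'click', '2024-03-05', '2024-03-05 11:00'),
    (1, 'buy',   '2024-03-06', '2024-03-06 09:00'),
    (2, 'view',  '2024-03-03', '2024-03-03 08:00'),
    (2, 'click', '2024-03-07', '2024-03-07 12:00'),
    (3, 'view',  '2024-03-04', '2024-03-04 07:00'),
    (3, 'view',  '2024-02-01', '2024-02-01 07:00');
""")

query = """
WITH ranked_events AS (
    SELECT user_id,
           event_type,
           COUNT(*) OVER (PARTITION BY user_id) AS event_count,
           ROW_NUMBER() OVER (
               PARTITION BY user_id ORDER BY event_ts DESC
           ) AS recency_rank
    FROM events
    -- Assumed partition column, left unwrapped so a warehouse can prune on it
    WHERE event_date >= date(:as_of, '-7 days')
      AND event_date < :as_of
)
SELECT user_id, event_count, event_type AS latest_event_type
FROM ranked_events
WHERE recency_rank = 1
-- user_id breaks ties in event_count so the top-N cut is deterministic
ORDER BY event_count DESC, user_id
LIMIT :top_n
"""
top_users = conn.execute(query, {"as_of": "2024-03-08", "top_n": 2}).fetchall()
print(top_users)  # [(1, 3, 'buy'), (2, 2, 'click')]
```

The two window functions produce the count and the latest event from one reference to `events`, avoiding a correlated subquery per user.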

## Tips

- Mention your SQL dialect upfront to get the right syntax immediately
- If you know the table names, include them -- otherwise Claude will help you find them
- For queries that write data, specify whether they must be idempotent (safe to re-run) or are one-time
- For recurring queries, mention whether the date range should be parameterized
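
A minimal sketch of a recurring load that is both idempotent and parameterized, using delete-then-insert inside one transaction on SQLite (`MERGE` or a partition overwrite are alternatives where supported). The tables, rows, and `refresh_daily_orders` helper are hypothetical.

```python
import sqlite3

conn = sqlite3.connect(":memory:")
# Hypothetical schema and rows, for illustration only.
conn.executescript("""
CREATE TABLE orders (order_date TEXT);
CREATE TABLE daily_orders (order_date TEXT, order_count INTEGER);
INSERT INTO orders VALUES ('2024-01-01'), ('2024-01-01'), ('2024-01-02'), ('2024-01-03');
""")


def refresh_daily_orders(conn, start, end):
    """Hypothetical helper: rebuild summary rows for dates in [start, end)."""
    params = {"start": start, "end": end}
    with conn:  # commits both statements, or rolls back on an exception
        conn.execute(
            "DELETE FROM daily_orders WHERE order_date >= :start AND order_date < :end",
            params,
        )
        conn.execute(
            "INSERT INTO daily_orders (order_date, order_count) "
            "SELECT order_date, COUNT(*) FROM orders "
            "WHERE order_date >= :start AND order_date < :end "
            "GROUP BY order_date",
            params,
        )


refresh_daily_orders(conn, "2024-01-01", "2024-01-03")
refresh_daily_orders(conn, "2024-01-01", "2024-01-03")  # re-run adds no duplicates
summary = conn.execute(
    "SELECT order_date, order_count FROM daily_orders ORDER BY order_date"
).fetchall()
print(summary)  # [('2024-01-01', 2), ('2024-01-02', 1)]
```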
